# Give Claude access to your tools
Source: https://claude.com/docs/claude-tag/admins/add-connections

Add connectors so Claude Tag acts in your tools with its own credentials. Covers service accounts, bundles, allowed websites, domain entries, and plugins.

> [!TIP]
>
> Claude starts delivering work before you connect anything. On Slack content alone, it can [catch a team up on a channel or thread](/docs/claude-tag/users/use-cases/catch-up), [triage a request channel](/docs/claude-tag/users/use-cases/triage-requests), [turn a discussion into a doc](/docs/claude-tag/users/use-cases/create-artifacts), and [track a project from channel history](/docs/claude-tag/users/use-cases/track-projects).

A connector gives Claude its own credential for one of your tools, like a Datadog API key or a warehouse service account, so Claude can act in that tool from Slack channels. This page is for the admins who add connectors and decide where they apply. To let Claude act as a member with that member's own claude.ai connectors, see [Personal connectors](/docs/claude-tag/concepts/personal-connectors) instead.

Adding connectors and bundles requires the **Owner** role or the [**Claude Tag Admin** permission](/docs/claude-tag/admins/restrict-access#delegate-claude-tag-administration) in your Claude organization. You manage both in [**Organization settings > Claude Tag**](https://claude.ai/admin-settings/claude-tag), under **Claude's access**, which appears once the **Enable Claude Tag in Slack** switch is on.

Connectors belong to the [agent identity](/docs/claude-tag/concepts/agent-identity), not to any person. Personal claude.ai connectors apply in one-to-one DMs. Claude can also [use a member's own connectors in a channel](/docs/claude-tag/concepts/personal-connectors) for that member's own tasks, after the member allows it.

## Decide what to connect

Six categories cover most of the work teams give Claude. You can add any service with an HTTP API; start with the categories that match what your teams already do.

Read-only connectors are most useful in combination: an answer that joins the ticket, the deploy, and the error rate needs all three systems connected.

| Connect | Examples | Recommended access | What it adds |
| :- | :- | :- | :- |
| Knowledge and docs | Google Drive, [Notion](/docs/claude-tag/admins/connections/notion), [Confluence](/docs/claude-tag/admins/connections/atlassian) | Read | Answers grounded in design docs, runbooks, and prior decisions |
| Code | GitHub, [GitLab](/docs/claude-tag/admins/connections/gitlab) | Read and write | On GitHub, branches, pull requests, review, and CI follow-up through the [Claude GitHub App](/docs/claude-tag/admins/configure-github). On GitLab, issues, merge request comments, and pipeline checks through its API |
| Data warehouse | BigQuery, [Snowflake](/docs/claude-tag/admins/connections/snowflake), Redshift | Read | Data questions answered with charts in the thread; recurring reports |
| Monitoring | [Sentry](/docs/claude-tag/admins/connections/sentry), [Datadog](/docs/claude-tag/admins/connections/datadog), [PagerDuty](/docs/claude-tag/admins/connections/pagerduty) | Read | Logs, metrics, and errors for debugging and incident work |
| Issue tracking | [Linear](/docs/claude-tag/admins/connections/linear), [Asana](/docs/claude-tag/admins/connections/asana), [Jira](/docs/claude-tag/admins/connections/atlassian) | Read and write | Tickets filed and status updates posted where the work lives |
| Go-to-market | [HubSpot](/docs/claude-tag/admins/connections/hubspot), [Gong](/docs/claude-tag/admins/connections/gong), [Salesforce](/docs/claude-tag/admins/connections/salesforce) | Read | Pipeline and customer state for account questions |

Per-service instructions, with the credential fields and allowed-websites values, are in the [connection guides](/docs/claude-tag/admins/connections/overview).

### Create a dedicated account per service

> [!WARNING]
>
> The credential you connect is Claude's account in that tool, not yours. Anyone in a channel where the connector applies can use it through Claude, so connect a dedicated identity you control rather than your personal login.

For each tool, create that identity specifically for the agent rather than reusing a shared bot key. The pattern depends on the service.

| Service type | Recommended pattern |
| :- | :- |
| Google Workspace (Drive, Calendar, Docs) | Create a virtual user like `claude@yourcompany.example.com` and share the folders and calendars it needs. If you use a GCP service-account key with domain-wide delegation (DWD), restrict the delegation to that single subject and the minimum OAuth scopes; DWD can otherwise impersonate any user in your domain. |
| SaaS with native service accounts (Datadog, Snowflake, Sentry) | Create a service account in that tool's admin, scope it to the project or read-only role, and use its API key |
| SaaS without service accounts (Linear, Asana) | Create a dedicated user seat for the agent and use a personal access token from that seat |
| Cloud APIs (AWS, GCP) | Create a dedicated IAM principal with the narrowest policy that covers the work |

A dedicated account keeps the agent's activity separately auditable in each tool's logs and lets you revoke its access without touching anyone else's. Grant read-only wherever the categories above say read; Claude can never exceed what the key allows.
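For a cloud API, "the narrowest policy that covers the work" usually means naming individual actions and resources. This minimal sketch assumes the work is reading files from one Amazon S3 bucket and builds an IAM policy document for only that. The bucket name and function name are hypothetical; substitute the actions your own work needs.

```python
import json


def read_only_bucket_policy(bucket: str) -> dict:
    """Hypothetical helper: an IAM policy that can list and read one S3 bucket."""
    bucket_arn = f"arn:aws:s3:::{bucket}"
    return {
        "Version": "2012-10-17",
        "Statement": [
            # Listing is granted on the bucket itself.
            {"Effect": "Allow", "Action": ["s3:ListBucket"], "Resource": [bucket_arn]},
            # Reading is granted on the objects inside the bucket.
            {"Effect": "Allow", "Action": ["s3:GetObject"], "Resource": [f"{bucket_arn}/*"]},
        ],
    }


# Assumption: "example-team-reports" is a placeholder bucket name.
print(json.dumps(read_only_bucket_policy("example-team-reports"), indent=2))
```

The policy grants no write or delete actions, so a principal that holds only this policy can't change the bucket, whatever someone asks Claude to do.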

If someone else administers a service, [send them a setup link](#send-a-setup-link-to-another-admin), or send them this message:

```text
Please create a service account in [service] for our Claude agent, scoped to [read-only / the specific project], and send me the credential through [your secrets channel]. It will be used by an org-managed agent, with the credential injected at a network proxy outside the agent's sandbox. Details: https://claude.com/docs/claude-tag/admins/add-connections
```

### Limit access to specific resources

A connector has no setting for which pages, folders, or projects Claude can reach inside a tool. The connector's reach is whatever the connected account can access in that tool. To narrow Claude to a subset, narrow the account:

* **Confluence or another wiki:** give the service account read access to only the spaces or pages Claude should see
* **Google Drive:** share only the relevant folders with the dedicated Google account; see [Google Workspace](/docs/claude-tag/admins/connections/google)
* **Project or ticket trackers:** add the service account to only the projects it needs

The host, path, and method restrictions on a credential control which API endpoints Claude can call, not which records those endpoints return. Use them alongside account-level scoping, not instead of it.
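The difference between the two kinds of limit can be sketched with a toy wiki. The page names, space names, path, and functions are all hypothetical; the sketch only models an endpoint restriction and an account's permissions as two separate checks.

```python
# Hypothetical wiki content: page name -> space it lives in.
PAGES = {"runbook": "ENG", "salaries": "HR"}


def endpoint_allowed(method: str, path: str) -> bool:
    """Credential restriction (assumed rule): only GET under /api/pages."""
    return method == "GET" and path.startswith("/api/pages")


def list_pages(method: str, path: str, account_spaces: set) -> list:
    """Apply the endpoint check, then return what the account can read."""
    if not endpoint_allowed(method, path):
        raise PermissionError(f"{method} {path} is not allowed")
    # The service, not the credential restriction, decides which records come back.
    return sorted(page for page, space in PAGES.items() if space in account_spaces)


print(list_pages("GET", "/api/pages", {"ENG", "HR"}))  # ['runbook', 'salaries']
print(list_pages("GET", "/api/pages", {"ENG"}))        # ['runbook']
```

Both calls pass the same endpoint restriction. Only narrowing the account removes the HR page from the results.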

For a shared or external channel, put the narrowed credential in its own [bundle](#create-a-bundle) and add only that channel under the bundle's **Where it applies**, so the credential is unavailable elsewhere.

## Add a connector

The first credential you add for a service from the **Claude's connectors** tab is on in every workspace and channel as soon as you save it. You can give it narrower reach:

* **One workspace or channel from the start**: [connect it from that place's page](#connect-a-service-for-one-workspace-or-channel) instead.
* **Some channels**: add it from the **Claude's connectors** tab, then [restrict it on its page](#restrict-a-connector-to-some-channels).
* **Off everywhere until you choose where it applies**: add it to a new [bundle](#create-a-bundle) instead.

If the service, or a custom connector's host, is already on the **Claude's connectors** tab, the new credential starts off everywhere until you choose where it applies.
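These starting points can be summarized as a small decision function. This is a sketch of the rules on this page, not product code; the function, its arguments, and its labels are hypothetical, and it assumes that whether the service is already listed matters only when you add the credential from the **Claude's connectors** tab.

```python
def initial_reach(added_from: str, already_listed: bool = False) -> str:
    """Hypothetical model of where a new credential applies right after saving."""
    if added_from == "place_page":
        return "that workspace or channel only"
    if added_from == "new_bundle":
        # A new bundle applies nowhere until you choose its places.
        return "off everywhere"
    if added_from == "connectors_tab":
        # Assumption: only this path depends on the service already being listed.
        return "off everywhere" if already_listed else "on everywhere"
    raise ValueError(f"unknown starting point: {added_from}")


print(initial_reach("connectors_tab"))                       # on everywhere
print(initial_reach("connectors_tab", already_listed=True))  # off everywhere
```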

**1. Open Claude's connectors**

Go to [**Organization settings > Claude Tag**](https://claude.ai/admin-settings/claude-tag). Under **Claude's access**, select the **Claude's connectors** tab and click **Add**.

**2. Pick the service**

In the **Add a connector** dialog, search for the service and select it. A service Claude already holds a credential for shows **Connected**. For GitHub, see [Configure GitHub access](/docs/claude-tag/admins/configure-github). For a service that isn't listed, select **Custom connector** at the bottom of the list; see [Connect a service that isn't in the list](#connect-a-service-that-isn%E2%80%99t-in-the-list).

For a service that offers a sign-in as well as a key, such as Amplitude, the dialog then shows **How Claude authenticates**. Leave **Paste an API key** selected, or select the sign-in option, such as **Sign in to Amplitude as Claude**, and click **Continue to** *service*.

**3. Enter the credential**

In the connect form, enter the credential from the service's [dedicated account](#create-a-dedicated-account-per-service). On the form's **Advanced** tab, check the hosts under **Allowed websites** (see [Set allowed websites](#set-allowed-websites)), then click **Connect**.

If you chose the sign-in option, click the form's sign-in button, such as **Sign in with Amplitude**, and sign in with an account made for Claude.

After you click **Connect**, the connector's page opens. In the **Access from** table, the line under the new credential's name reads one of two ways:

* **On for all of Slack.** when the credential applies everywhere
* **Not assigned yet. Choose where Claude can use it.** when it waits for you to pick its places under **Assign access**

### Connect a service for one workspace or channel

To connect a service that applies in one workspace or channel only, start from that place's page instead of the **Claude's connectors** tab.

**1. Open the place's page**

Go to [**Organization settings > Claude Tag**](https://claude.ai/admin-settings/claude-tag). Under **Claude's access**, select the **Channels** tab and open the workspace's or channel's page.

**2. Pick the service**

On that page, click **Add** under **Claude's access** and select **Connector**. On the dialog's **Connectors** tab, select the service under **Connect new**, or select **Custom connector** there for a service that isn't listed, and click **Continue**.

**3. Enter the credential**

In the connect form, enter the credential from the service's [dedicated account](#create-a-dedicated-account-per-service) and click **Connect**.

The credential is added only to that workspace or channel, and a workspace's credential reaches every channel in it. To use it in more places, open the connector's page and pick it in each place's row under **Assign access**. For a place that isn't listed, select **Add place**.

### Set allowed websites

Under **Allowed websites** in the connect form, list the hosts a credential may be sent to. A wildcard works only as the leftmost label, like `*.example.com`, and covers subdomains at any depth but not `example.com` itself. You can't enter `*` alone here, because a credential is always limited to specific hosts. To let Claude reach any host through [Agent Proxy](/docs/claude-tag/concepts/agent-identity#agent-proxy) without a credential, see [Allow all hosts](#allow-all-hosts).

> [!NOTE]
>
> You can't save a connector whose **Allowed websites** include an `anthropic.com`, `claude.ai`, or `claude.com` host, such as `api.anthropic.com`.
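To check a list of hosts before you enter it, you can model these rules in a few lines. This is a minimal sketch, not the form's actual validation; the function names are hypothetical.

```python
RESERVED_DOMAINS = ("anthropic.com", "claude.ai", "claude.com")


def is_valid_entry(entry: str) -> bool:
    """Hypothetical check for one Allowed websites entry."""
    host = entry[2:] if entry.startswith("*.") else entry
    # Rejects a bare "*" and any wildcard that isn't the leftmost label.
    if not host or "*" in host:
        return False
    # A reserved domain also covers hosts under it, such as api.anthropic.com.
    return not any(host == d or host.endswith("." + d) for d in RESERVED_DOMAINS)


def host_matches(entry: str, host: str) -> bool:
    """Return True if the entry covers the host."""
    if entry.startswith("*."):
        # Keep the leading dot so the bare domain and look-alike names don't match.
        return host.endswith(entry[1:])
    return host == entry


print(host_matches("*.example.com", "a.b.example.com"))  # True
print(host_matches("*.example.com", "example.com"))      # False
print(is_valid_entry("api.anthropic.com"))               # False
```

If a service uses both `example.com` and its subdomains, list both `example.com` and `*.example.com`.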

Check the host against your account's region before saving, because some services prefill a default host that may not match it. A Datadog key, for example, works only against your account's Datadog site, like `api.datadoghq.com` or `api.datadoghq.eu`.

Where the connect form has a **Test connection** button, the test may check the service's default host rather than the one you entered, so a key for a regional or self-hosted instance can fail the test and still work. Replace the prefilled host with your service's API host rather than adding yours alongside it. You can save the connector even if the test fails, and the credential is sent only to the hosts you listed.

To change a credential's name or hosts after saving, open the **⋮** menu on its row in the connector page's **Access from** table and select **Edit**. Where the **Edit connection** dialog lets you change the hosts, the field is labeled **Allowed hosts**.

### Send a setup link to another admin

When someone else holds a service's secret, send them a setup link instead of collecting the secret yourself. In the service's connect form, click **Copy setup link for another admin**. Whoever opens the link signs in to your Claude organization and submits the credential there. They don't need an admin role.

> [!NOTE]
>
> Setup links work for the Bearer and Basic credential types and can't carry path prefixes. For other types, or when the credential has path prefixes, the button is unavailable. To limit a credential a teammate submits through a setup link to specific paths, [restrict it by path](#restrict-by-path-or-method) after you approve it.

After the teammate submits the credential, it waits for your approval. Open the [**Requests** tab](https://claude.ai/admin-settings/notifications?tab=requests) in admin settings on claude.ai, which you reach from **Notifications** or the bell at the top. In Enterprise organizations that have **Home**, the tab is under **Home**. Click **Review** on the **Approval needed** row, then click **Approve** or **Reject**. The credential becomes active only after you approve it.

A link that hasn't been used yet is listed in one of two places:

* **If the service already has a connector page**: the link shows there as a row in **Access from** that reads **Setup link waiting for a teammate**, or **Setup link expired** once it lapses
* **If no connector covers the service yet**: the link is listed on the **Claude's connectors** tab, under **Setup links waiting for a teammate**

In both places, the row's **⋮** menu has **Revoke link**, and **Copy link for another admin** until the link expires.
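The life of a setup link can be sketched as a small state machine. The state names, event names, and functions are hypothetical labels for the steps in this section, not values the product exposes.

```python
# Hypothetical state and event names: state -> {event: next state}.
TRANSITIONS = {
    "waiting": {"submit": "pending_approval", "expire": "expired", "revoke": "revoked"},
    "expired": {"revoke": "revoked"},
    "pending_approval": {"approve": "active", "reject": "rejected"},
}


def can_send_link(credential_type: str, path_prefixes: list) -> bool:
    """Links work only for Bearer and Basic credentials without path prefixes."""
    return credential_type in {"Bearer", "Basic"} and not path_prefixes


def advance(state: str, event: str) -> str:
    """Return the next state, or raise if the event isn't possible from this state."""
    try:
        return TRANSITIONS[state][event]
    except KeyError:
        raise ValueError(f"can't {event} from {state}") from None


state = "waiting"
for event in ("submit", "approve"):
    state = advance(state, event)
print(state)  # active
```

The only path to `active` runs through `approve`, so a submitted credential does nothing until you review it.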

### Claude Tag connectors vs personal claude.ai connectors

The **Add a connector** dialog lists services Claude can hold its own credential for, not the connectors your organization or its members have set up on claude.ai. A Claude Tag connector authenticates the agent, not a person; a connector on someone's personal claude.ai account doesn't appear there. For Google services, use a service-account key or sign in with an account made for Claude, both of which give the agent one credential with access to the data the channel needs. Personal connectors keep working in [DMs](/docs/claude-tag/concepts/agent-identity#direct-message-channels).

## Change an existing connector

You change where a connector applies, and which credentials it holds, on the connector's page. To open it, go to [**Organization settings > Claude Tag**](https://claude.ai/admin-settings/claude-tag), select the **Claude's connectors** tab under **Claude's access**, and select the connector. On that page, **Assign access** lists where Claude can use the connector, and the **Access from** table lists each credential Claude holds for the service.

### Restrict a connector to some channels

For a connector you added from the **Claude's connectors** tab, the **Access** column of the **Slack** row under **Assign access** holds its first credential, so every workspace and channel has it.

**Assign access** can't move every credential. When a bundle holds the connector's credential along with other access, such as other connectors, **Assign access** can't add that credential to a place or take it off one. If **Assign access** refuses a credential with "This credential was added for one place only", that credential stays where it is. To use the service in another place, connect it again there, as [Use a different credential in one workspace or channel](#use-a-different-credential-in-one-workspace-or-channel) describes.

**1. Open the connector's page**

Go to [**Organization settings > Claude Tag**](https://claude.ai/admin-settings/claude-tag). Under **Claude's access**, select the **Claude's connectors** tab, then select the connector to open its page.

**2. Take the credential off the Slack row**

Under **Assign access**, open the picker in the **Access** column of the **Slack** row and clear the credential's checkbox.

**3. Add each place that keeps the connector**

Click **Add place** and choose the workspace or channel under **Where**. The dialog fills in one of the connector's credentials under **Credential**, which you can change if the connector holds more than one. Click **Add**, and repeat for each place that should keep the connector. A workspace you add also covers every channel in it.

**4. Save**

Click **Save changes**.

Each row's **Access** picker lists the connector's own credentials first, then each bundle on the **Bundles** tab that holds one of its credentials. Selecting a bundle there attaches that bundle at the place, along with everything else the bundle holds.

### Manage a connector's credentials

A connector's credentials are listed in the **Access from** table on its page, which you open by selecting the connector on the **Claude's connectors** tab.

* **Edit, rotate, or remove a credential**: open the row's **⋮** menu and select **Edit**, **Rotate secret** where the credential type supports it, or **Remove credential**
* **Add a second credential for the same service**: open the **⋮** menu at the top of the connector's page and select **Add credential**. A second credential is off everywhere until you choose where Claude may use it under **Assign access**.
* **Remove the connector and all its credentials**: select **Remove connector** from the menu at the top of its page. If a bundle holds one of its credentials, delete that credential on the bundle's page first.

The table's **Set by** column reads **Here** for a credential added directly, or names the bundle for a credential that a bundle on the **Bundles** tab holds. A credential whose **Set by** column names a bundle has no **Remove credential**; remove it on that bundle's page instead.

### Use a different credential in one workspace or channel

To give one workspace or channel its own credential for a service Claude already holds a credential for, start from that place's page and follow [Connect a service for one workspace or channel](#connect-a-service-for-one-workspace-or-channel). Under **Connect new**, the service shows **Connect a different** *service* **credential** under its name.

* **If the place has its own credential for that service**: the new one replaces it
* **If the place inherits the service**: Claude uses the new credential there instead of the one it inherits from its workspace or from **Slack**

Where the credential can't be changed at that place, such as when a channel rule brings the service there, the row is unavailable and says why.
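Inheritance here behaves like a most-specific-first lookup. This minimal sketch assumes one credential per service at each place and leaves out bundles and channel rules; the place names, credential names, and function are hypothetical.

```python
from typing import Optional

# Hypothetical assignments: place -> {service: credential name}.
assignments = {
    "Slack": {"datadog": "dd-org-readonly"},
    "#incidents": {"datadog": "dd-incidents"},
}


def credential_for(service: str, channel: str, workspace: str) -> Optional[str]:
    """Check the channel, then its workspace, then Slack as a whole."""
    for place in (channel, workspace, "Slack"):
        credential = assignments.get(place, {}).get(service)
        if credential is not None:
            return credential
    return None


print(credential_for("datadog", "#incidents", "eng"))     # dd-incidents
print(credential_for("datadog", "#platform-eng", "eng"))  # dd-org-readonly

# A workspace credential overrides Slack, but not a channel's own credential.
assignments["eng"] = {"datadog": "dd-eng"}
print(credential_for("datadog", "#platform-eng", "eng"))  # dd-eng
print(credential_for("datadog", "#incidents", "eng"))     # dd-incidents
```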

If you send a [setup link](#send-a-setup-link-to-another-admin) from the connect form, either for a custom connector or for a credential that replaces another, the place doesn't switch to the new credential on its own. Once the link is used, pick the new credential for the place under **Assign access** on the connector's page.

### Restrict by path or method

After you save a credential, you can narrow it further than its allowed websites. Select **Edit** from the **⋮** menu on its row in the connector page's **Access from** table. Where the credential has an allow rule, the **Edit connection** dialog lets you restrict it by HTTP method and path, for example to allow `GET` but not `DELETE`.

To narrow a credential before any channel can use it, add the connector to a new [bundle](#create-a-bundle), select **Edit** from the menu on its row under **What's in it**, and add the bundle's places last.

Agent Proxy starts applying an edit to a credential or a domain entry within about a minute after you save it, in existing threads as well as new ones. It checks the channel's credentials and domain entries first, then the workspace's, then the organization's, going in priority order within each level.

A request that matches no credential, no domain entry, and nothing in the environment's network access is blocked, apart from [GitHub API requests and git operations](/docs/claude-tag/concepts/security-and-data#network-egress), which a separate GitHub proxy handles. In an Anthropic-hosted environment, private IP ranges and cloud metadata endpoints stay blocked regardless.
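That evaluation order can be sketched as follows for an Anthropic-hosted environment. This is an illustration, not Agent Proxy's implementation: it checks only literal IP addresses for the private-range block, and it leaves out priority within a level, blocked domains, paths, wildcards, and GitHub traffic. All names and hosts are hypothetical.

```python
import ipaddress
from dataclasses import dataclass
from typing import Optional

LEVEL_ORDER = {"channel": 0, "workspace": 1, "organization": 2}


@dataclass(frozen=True)
class Rule:
    """Hypothetical rule: a credential, or a domain entry when credential is None."""
    level: str
    host: str
    methods: frozenset
    credential: Optional[str] = None


def is_internal_address(host: str) -> bool:
    """True for literal private or link-local IPs, such as 169.254.169.254."""
    try:
        address = ipaddress.ip_address(host)
    except ValueError:
        return False  # A hostname; this sketch doesn't resolve it.
    return address.is_private or address.is_link_local


def decide(method: str, host: str, rules: list, environment_hosts: set) -> str:
    if is_internal_address(host):
        return "blocked"
    # Channel rules are checked first, then workspace, then organization.
    for rule in sorted(rules, key=lambda r: LEVEL_ORDER[r.level]):
        if rule.host == host and method in rule.methods:
            return f"allowed with {rule.credential or 'no credential'}"
    # A domain entry limits the host to its methods, even if the environment allows it.
    if any(rule.host == host and rule.credential is None for rule in rules):
        return "blocked"
    return "allowed with no credential" if host in environment_hosts else "blocked"


rules = [
    Rule("organization", "api.example.com", frozenset({"GET"}), "org-key"),
    Rule("channel", "api.example.com", frozenset({"GET"}), "channel-key"),
]
print(decide("GET", "api.example.com", rules, set()))     # allowed with channel-key
print(decide("DELETE", "api.example.com", rules, set()))  # blocked
```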

## Create a bundle

A [bundle](/docs/claude-tag/concepts/glossary#access-bundle) is a named set of connectors, repositories, domain entries, plugins, and instructions that Claude takes on wherever the bundle applies. Use one to give a group of channels the same access, and to add a connector to only some channels from the start.

**1. Create the bundle**

Go to [**Organization settings > Claude Tag**](https://claude.ai/admin-settings/claude-tag). Under **Claude's access**, select the **Bundles** tab and click **Add**. In the **Create a bundle** dialog, enter a **Name** and an optional **Description**, pick a **Color** and **Icon**, and click **Create**. The bundle's page opens.

**2. Add what's in it**

Under **What's in it**, click **Add** and choose **Connector**, **Repository**, **Domain**, or **Plugin**. Each item saves as soon as you add it. A connector added here applies only where the bundle applies.

**3. Choose where it applies**

Under **Where it applies**, turn on the switch in the **Slack** row to apply the bundle in every workspace and channel, or in a workspace's row to apply it in that workspace. For a channel, click **Add place**, choose the channel under **Where**, and click **Add**. Then click **Save changes**. A bundle applies nowhere until you turn on a row or add a place.

To add an existing bundle from a workspace or channel instead, open that place's page from the **Channels** tab, click **Add** under **Claude's access**, and select **Bundle**. [Attach bundles to workspaces and channels](/docs/claude-tag/admins/attach-to-scope) covers channel rules and how bundles combine.

Name a bundle after what it grants, since the name is what you'll read when deciding which bundles to add to a channel: `data-readonly`, `github-write`, `monitoring`, `gtm-tools`. A capability name stays meaningful when the same bundle serves several teams; a team name (`devprod-team`) works when one team's full access is the unit you'll reuse.

Use the bundle's **Instructions** section for guidance that should travel with its connectors; use [workspace or channel instructions](/docs/claude-tag/admins/attach-to-scope#add-custom-instructions) for guidance tied to a place.

### Why create more than one bundle

Multiple bundles let you grant access by capability and compose it per channel. For example, with separate `data-readonly`, `github-write`, and `monitoring` bundles, `#platform-eng` gets all three, `#gtm-analytics` gets only `data-readonly`, and `#incidents` gets `monitoring` plus `github-write`. Each credential is defined once, so rotating a Datadog key means editing one bundle without touching the others.
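That composition can be sketched as a union of sets. The bundle and channel names come from the example; the items inside each bundle and the function are hypothetical, and the sketch ignores blocked domains and channel rules.

```python
# Assumption: the contents of each bundle are placeholders.
BUNDLES = {
    "data-readonly": {"snowflake"},
    "github-write": {"repo:example/app"},
    "monitoring": {"datadog", "sentry"},
}

CHANNEL_BUNDLES = {
    "#platform-eng": ["data-readonly", "github-write", "monitoring"],
    "#gtm-analytics": ["data-readonly"],
    "#incidents": ["monitoring", "github-write"],
}


def access_for(channel: str) -> list:
    """Combine the contents of every bundle that applies to the channel."""
    items = set()
    for bundle in CHANNEL_BUNDLES.get(channel, []):
        items |= BUNDLES[bundle]
    return sorted(items)


print(access_for("#gtm-analytics"))  # ['snowflake']
print(access_for("#incidents"))      # ['datadog', 'repo:example/app', 'sentry']
```

Here `datadog` is defined once, in `monitoring`, so one edit to that bundle reaches both `#platform-eng` and `#incidents`.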

A connector you add under a bundle's **What's in it** gets a new credential that belongs to that bundle. You can't pick a credential you already added on the **Claude's connectors** tab or in another bundle. To use one credential in several places, set it up in one of these ways:

* **In a bundle of its own**: add the connector to a bundle that holds nothing else, then add each place that needs the service under that bundle's **Where it applies**.
* **On the Claude's connectors tab**: [add the connector](#add-a-connector) there. A service's first credential is on in every workspace and channel as soon as you save it, so [choose its places under **Assign access**](#restrict-a-connector-to-some-channels) on the connector's page right after you save.

## Connect a service that isn't in the list

The **Add a connector** list covers common services, not the full set Claude can connect to. To connect any other app with an API, select **Custom connector** at the bottom of the list in the **Add a connector** dialog. See the [custom connector guide](/docs/claude-tag/admins/connections/custom) for the form fields, credential types, and how to add a custom MCP server.

For a custom connector, choose the **Credential type** that matches how the service authenticates:

| Credential type | Use for |
| :- | :- |
| Bearer | API keys and OAuth bearer tokens. Most SaaS REST APIs. |
| Basic | HTTP Basic authentication. |
| Body parameter | A token the API expects in the request body or query string instead of a header. |
| AWS SigV4 | Signed requests to AWS service endpoints with an access key pair. |
| GCP access token (with Service Account Key) | Google Cloud APIs via a service-account JSON key. Google Workspace services like Drive and Calendar also use this; see [the Google guide](/docs/claude-tag/admins/connections/google). |
| GCP IAP (with Service Account Key) | Google Cloud services behind Identity-Aware Proxy. |
| OAuth 2.0 JWT bearer | Server-to-server OAuth. |
| OAuth 2.0 client credentials | Server-to-server OAuth. Salesforce uses this. |
| MCP Connector | Sign in once as an admin; the agent acts as that account. The picker offers a fixed set of providers plus the [remote MCP connectors](/docs/connectors/custom/add-unlisted) your organization has added on claude.ai, which can use [fixed headers](/docs/claude-tag/admins/connections/custom#connect-an-mcp-server-with-a-sign-in-or-fixed-headers) instead of a sign-in. The **MCP Connector** type can't connect other OAuth APIs. |

For GitHub repositories, use the Claude GitHub App at [Configure GitHub access](/docs/claude-tag/admins/configure-github) rather than a credential from this table.

Agent Proxy injects credentials at the network boundary, outside the sandbox. A request to a host you haven't allowed is blocked, not sent. See [how Agent Proxy works](/docs/claude-tag/concepts/agent-identity#agent-proxy).
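To show what injection means for the Bearer and Basic types, this minimal sketch adds the standard HTTP `Authorization` header to a request that left the sandbox without one. It isn't Agent Proxy's code: the hosts, secrets, and function names are hypothetical, it assumes the standard header is the one used, and it leaves out hosts allowed without a credential.

```python
import base64


def bearer(token: str) -> str:
    """Standard Bearer scheme: the token follows the scheme name."""
    return f"Bearer {token}"


def basic(user: str, password: str) -> str:
    """Standard Basic scheme: base64 of "user:password"."""
    encoded = base64.b64encode(f"{user}:{password}".encode("utf-8")).decode("ascii")
    return f"Basic {encoded}"


# Hypothetical store on the proxy side; the sandbox never reads it.
CREDENTIALS = {
    "api.example.com": bearer("placeholder-token"),
    "legacy.example.com": basic("claude", "placeholder-password"),
}


def inject(host: str, headers: dict) -> dict:
    """Return a copy of the headers with the host's credential, or refuse the request."""
    if host not in CREDENTIALS:
        raise PermissionError(f"{host} is not allowed")
    return {**headers, "Authorization": CREDENTIALS[host]}


sandbox_headers = {"Accept": "application/json"}
print(inject("api.example.com", sandbox_headers)["Authorization"])  # Bearer placeholder-token
```

Because the header is added to a copy outside the sandbox, the sandbox's own request never contains the secret.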

You can also add connectors from a channel's [Configure page](/docs/claude-tag/users/good-habits#configure-claude-for-a-channel). The option to add one appears there only for people who can manage Claude's setup for that channel or for the whole organization. [Channel managers](/docs/claude-tag/admins/restrict-access#delegate-channel-setup-to-channel-managers) can manage setup for their assigned channels. Other channel members see the channel's connectors on the Configure page but can't add one.

## Allow a host without a credential

Claude does channel work in an isolated [sandbox](/docs/claude-tag/concepts/agent-identity#channel-sessions). A network request is traffic the sandbox sends to a host, such as an API call, a `curl` fetch, or a package install. Before Claude can make one from a channel, one of three settings, called the allow layers, has to allow the destination host:

* **A domain entry**: a hostname added to a bundle that applies to the channel. Requests to it pass with no credential attached; see [Add a domain](#add-a-domain).
* **A [connector](#add-a-connector)**: a credential that applies to the channel. Requests matching its [allowed websites](#set-allowed-websites) pass with that credential attached, unless a domain entry takes priority, [as one can over a federated connection](/docs/claude-tag/admins/federated-access/troubleshooting#requests-from-claude-arrive-with-no-token).
* **The channel's [environment](/docs/claude-tag/concepts/glossary#environment)**: the compute configuration the channel's sessions run in, which carries its own network access setting, starting at the **Limited access** level that covers common package registries. Requests to hosts it allows pass with no credential; see [Broad web access through the environment](#broad-web-access-through-the-environment).

In an Anthropic-hosted environment, a host that none of these allows stays unreachable. A [self-hosted Agent Proxy](/docs/claude-tag/concepts/security-and-data#what-a-self-hosted-agent-proxy-sends-to-anthropic) refuses a request to a host that no domain entry or connector allows, apart from [a few cases](https://code.claude.com/docs/en/self-hosted-agent-proxy#path-of-a-session%E2%80%99s-request-through-the-agent-proxy) such as the [Anthropic hosts allowed by default](https://code.claude.com/docs/en/self-hosted-agent-proxy-reference#anthropic-hosts-allowed-by-default).

When more than one bundle applies to a channel, the entries of all of them apply. None of these settings governs web search, because searching happens on Anthropic's servers rather than in the sandbox. See [Web search vs. network requests](#web-search-vs-network-requests).

In an Anthropic-hosted environment, these requests follow other rules:

* **GitHub API requests and git operations**: they go through a separate GitHub proxy, so none of these settings govern them. That proxy limits them to the repositories you [granted to the channel](/docs/claude-tag/admins/configure-github#grant-repository-access), except that git may still be able to clone public repositories you didn't grant. For sessions behind a self-hosted Agent Proxy, check the [git and GitHub limits](https://code.claude.com/docs/en/self-hosted-agent-proxy-deploy#git-and-github-limits-behind-a-self-hosted-agent-proxy).
* **Pages Claude opens with its built-in [fetch tool](/docs/claude-tag/concepts/agent-identity#web-search-vs-network-requests)**: they follow the [environment's network access setting](#broad-web-access-through-the-environment). Domain entries and connectors apply to requests that go through [Agent Proxy](/docs/claude-tag/concepts/agent-identity#agent-proxy), not to these pages.
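Which setting matters depends on how the request is made. This minimal sketch models that routing for an Anthropic-hosted environment; the request kinds, field names, hosts, and repository are hypothetical, hosts match exactly, and it leaves out web search and the public-clone exception.

```python
from dataclasses import dataclass


@dataclass(frozen=True)
class ChannelAccess:
    """Hypothetical summary of what applies to one channel."""
    domain_entries: frozenset
    connector_hosts: frozenset
    environment_hosts: frozenset
    granted_repos: frozenset


def is_reachable(kind: str, target: str, access: ChannelAccess) -> bool:
    if kind == "github":
        # The separate GitHub proxy looks at granted repositories.
        return target in access.granted_repos
    if kind == "fetch_tool":
        # The fetch tool follows only the environment's network access setting.
        return target in access.environment_hosts
    if kind == "sandbox":
        # Any one of the three allow layers is enough.
        return target in (
            access.domain_entries | access.connector_hosts | access.environment_hosts
        )
    raise ValueError(f"unknown request kind: {kind}")


access = ChannelAccess(
    domain_entries=frozenset({"status.example.org"}),
    connector_hosts=frozenset({"api.example.com"}),
    environment_hosts=frozenset({"pkgs.example.net"}),
    granted_repos=frozenset({"example/app"}),
)
print(is_reachable("sandbox", "status.example.org", access))     # True
print(is_reachable("fetch_tool", "status.example.org", access))  # False
```

The same host can be reachable with `curl` from the sandbox and still blocked for the fetch tool.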

### Add a domain

A domain entry allowlists one hostname for every channel a bundle applies to. After you add it, [Agent Proxy](/docs/claude-tag/concepts/agent-identity#agent-proxy) forwards the requests the entry allows, and the entry attaches no credential to them.

Open the bundle's page from the **Bundles** tab under **Claude's access** in [**Organization settings > Claude Tag**](https://claude.ai/admin-settings/claude-tag). Under **What's in it**, click **Add** and choose **Domain**. To add the domain for one workspace or channel instead, open that place's page from the **Channels** tab, click **Add** under **Claude's access**, and select **Domain**. Fill in the **Add a domain** dialog and click **Add**:

* **Domain**: the hostname to allow; a wildcard is allowed as the leftmost label, like `*.example.com`, and covers subdomains at any depth but not `example.com` itself
* **Ports**: `443` unless the service listens on another port
* **Advanced**: the HTTP methods the entry allows, which are **Read-only** (`GET`, `HEAD`, and `OPTIONS`) unless you change them. Select **All methods** or **Custom** for a host that needs other methods, such as the `POST` requests an MCP server or `git clone` sends. To allow only some paths, enter regular expressions such as `^/api/` under **Path patterns (optional)**.

For example, to let Claude check a vendor's status API at `status.example.org`, enter `status.example.org` in the **Domain** field and leave the other fields as they are.
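The dialog's fields combine as conditions that must all hold. This minimal sketch models an entry so you can try out a path pattern; it isn't the product's matcher. The class is hypothetical. Path patterns are RE2 regular expressions that can match anywhere in the path unless you anchor them with `^`; the sketch uses Python's regular expressions, which are close enough for simple patterns.

```python
import re
from dataclasses import dataclass
from urllib.parse import urlsplit

READ_ONLY = frozenset({"GET", "HEAD", "OPTIONS"})


@dataclass(frozen=True)
class DomainEntry:
    """Hypothetical model of the Add a domain fields, with the dialog's defaults."""
    domain: str
    ports: frozenset = frozenset({443})
    methods: frozenset = READ_ONLY
    path_patterns: tuple = ()

    def allows(self, method: str, url: str) -> bool:
        parts = urlsplit(url)
        host = parts.hostname or ""
        port = parts.port or (443 if parts.scheme == "https" else 80)
        if self.domain.startswith("*."):
            host_ok = host.endswith(self.domain[1:])
        else:
            host_ok = host == self.domain
        # No patterns means every path; a pattern can match anywhere in the path.
        path_ok = not self.path_patterns or any(
            re.search(pattern, parts.path) for pattern in self.path_patterns
        )
        return host_ok and port in self.ports and method in self.methods and path_ok


status = DomainEntry("status.example.org")
print(status.allows("GET", "https://status.example.org/v1/summary"))   # True
print(status.allows("POST", "https://status.example.org/v1/summary"))  # False

api_only = DomainEntry("status.example.org", path_patterns=("^/api/",))
print(api_only.allows("GET", "https://status.example.org/admin"))      # False
```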

Typical entries are hosts the work calls without a key, such as a public API. In an Anthropic-hosted environment, common package registries are usually already reachable through the [environment's **Limited access** default](#broad-web-access-through-the-environment). A host that needs a credential belongs in a [connector](#add-a-connector) instead. Leave out hosts that a [federated connection](/docs/claude-tag/admins/federated-access/overview) covers, because the entry can make Claude's requests [go out with no token](/docs/claude-tag/admins/federated-access/troubleshooting#requests-from-claude-arrive-with-no-token). Entries appear under **What's in it** with the type **Domain**, and each entry's menu has **Edit** and **Remove**.

#### Allow a host that Claude reports as blocked

You don't have to predict the full list of hosts up front. When [Agent Proxy](/docs/claude-tag/concepts/agent-identity#agent-proxy) blocks a request because nothing allows the host, Claude says so in the thread and names the host. [Add that host as a domain](#add-a-domain) and retry.

In an Anthropic-hosted environment, the message "blocked by the network egress proxy" comes from Claude's built-in [fetch tool](/docs/claude-tag/concepts/agent-identity#web-search-vs-network-requests), and a domain entry doesn't clear it. For that message, give the channel an [environment that allows the host](#broad-web-access-through-the-environment).

#### Check a domain entry when the host stays blocked

If a host has a domain entry and Claude still reports it blocked, check these conditions in order:

* **The request didn't come from Claude's fetch tool.** Ask Claude in the thread how it tried to reach the host. In an Anthropic-hosted environment, pages Claude opens with its built-in [fetch tool](/docs/claude-tag/concepts/agent-identity#web-search-vs-network-requests) follow the [environment's network access setting](#broad-web-access-through-the-environment).
* **The bundle applies to the channel.** The bundle's **Where it applies** list must include the channel, its workspace, a channel group that matches it, or **Slack**; see [Attach bundles to workspaces and channels](/docs/claude-tag/admins/attach-to-scope).
* **The entry matches the exact host.** A wildcard like `*.example.com` doesn't cover `example.com` itself, and `www.example.com` and `example.com` are different hosts.
* **The request didn't move to another host.** If the page redirects, or loads from a CDN or a sign-in host, allow that host too; Claude names the host it was blocked on.
* **The port is listed.** This matters only when the service listens on a port other than 443.
* **No blocked domain covers the request.** Look for entries with a **Blocked** badge in the bundles that apply to the channel. See [Allowed and blocked domains](/docs/claude-tag/admins/attach-to-scope#allowed-and-blocked-domains) for when a block wins.
* **The method is allowed.** A **Read-only** entry doesn't allow `POST`, `PUT`, `PATCH`, or `DELETE` requests to the host.
* **A minute has passed since you saved the entry.** Agent Proxy picks up a new entry within about a minute, in existing threads as well as new ones, so retry in the same thread after a short wait.
* **The bundle applied before the thread started.** A bundle added to a channel after a thread started isn't guaranteed to reach that thread, so start a fresh thread to use its entries.
* **The request came from a channel, not a DM.** A bundle added to a channel doesn't apply in DMs.
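
For the exact-host, redirect, and port checks, it can help to list every host and port a URL passes through. This sketch reads the response headers that `curl -sIL <url>` prints from your own machine and collects each redirect target. The `hosts_in_chain` helper and the sample headers are hypothetical.

```python
from urllib.parse import urljoin, urlsplit


def hosts_in_chain(start_url, headers):
    """Return each distinct (host, port) in a redirect chain, in order. Hypothetical helper."""
    urls = [start_url]
    for line in headers.splitlines():
        name, _, value = line.partition(":")
        if name.strip().lower() == "location":
            # A Location value can be relative, so resolve it against the previous URL.
            urls.append(urljoin(urls[-1], value.strip()))
    seen = []
    for url in urls:
        parts = urlsplit(url)
        port = parts.port or (443 if parts.scheme == "https" else 80)
        if (parts.hostname, port) not in seen:
            seen.append((parts.hostname, port))
    return seen


# Assumption: made-up headers standing in for real curl output.
SAMPLE = """HTTP/2 301
location: https://www.example.com/docs

HTTP/2 302
location: https://login.example.net:8443/start

HTTP/2 200
"""

print(hosts_in_chain("https://example.com/docs", SAMPLE))
# [('example.com', 443), ('www.example.com', 443), ('login.example.net', 8443)]
```

Each pair in the result needs to be allowed. The sketch follows redirects only, so it won't list a CDN host that a page loads its assets from.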

> [!NOTE]
>
> [Agent Proxy](/docs/claude-tag/concepts/agent-identity#agent-proxy) carries only HTTP and HTTPS. A protocol that isn't HTTP, such as SSH, can't cross the proxy, so a domain entry doesn't make a host reachable over SSH.

### Block a domain

Block a domain to stop requests that a channel's sandbox sends through [Agent Proxy](/docs/claude-tag/concepts/agent-identity#agent-proxy) to a host that the channel could otherwise reach. For example, you can allow `*.example.com` and block `uploads.example.com` in the same bundle. In an Anthropic-hosted environment, GitHub API requests and git operations aren't affected, because they go through a separate GitHub proxy. For sessions behind a [self-hosted Agent Proxy](/docs/claude-tag/concepts/security-and-data#what-a-self-hosted-agent-proxy-sends-to-anthropic), check the [limits of blocking GitHub hosts](https://code.claude.com/docs/en/self-hosted-agent-proxy-deploy#limits-of-blocking-github-hosts-at-the-agent-proxy).

> [!NOTE]
>
> In an Anthropic-hosted environment, pages Claude opens with its [fetch tool](/docs/claude-tag/concepts/agent-identity#web-search-vs-network-requests) follow the [environment's network access setting](#broad-web-access-through-the-environment), and a block doesn't apply to them. To keep that tool from opening a blocked host in new sessions, give the [environment the channel's sessions use](/docs/claude-tag/admins/customize#which-environment-a-channel%E2%80%99s-sessions-use) a network access level below **Full access** that leaves the host out.

Open the bundle's page from the **Bundles** tab under **Claude's access** in [**Organization settings > Claude Tag**](https://claude.ai/admin-settings/claude-tag). Under **What's in it**, click **Add** and choose **Domain**. Select **Block**, fill in the fields, and click **Block domain**:

* **Domain**: the hostname to block. A wildcard such as `*.example.com` covers subdomains but not `example.com` itself.
* **Ports (optional)**: the ports to block. Leave the field empty to block every port.
* **Advanced**: the HTTP methods and paths to block. A new block covers every method and path. To block only some paths, enter regular expressions such as `^/api/npm/` under **Path patterns (optional)**. Blocking the whole host is more dependable than matching paths, so leave that field empty when you can.

The entry appears under **What's in it** with a **Blocked** badge.
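
One reason a whole-host block is more dependable is that the service might offer the same action through another method or path, and a pattern may match only one of those paths. This sketch compares the two kinds of block. The `blocks` helper, the hostname, and the request paths are hypothetical.

```python
import re


def blocks(entry_host, path_patterns, host, path):
    """Hypothetical block check for one exact host. No patterns means every path."""
    if host != entry_host:
        return False
    return not path_patterns or any(re.search(p, path) for p in path_patterns)


HOST = "packages.example.com"
PATTERNS = [r"^/api/npm/"]
OTHER_PATH = "/npm/pkg"  # the same package, served under another path

print(blocks(HOST, PATTERNS, HOST, "/api/npm/pkg"))  # True
print(blocks(HOST, PATTERNS, HOST, OTHER_PATH))      # False
print(blocks(HOST, [], HOST, OTHER_PATH))            # True
```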

To block a domain for one workspace or channel, add the block to a bundle that applies only there. If another bundle allows the same host, see [Allowed and blocked domains](/docs/claude-tag/admins/attach-to-scope#allowed-and-blocked-domains) for which entry wins.

#### Requests a blocked domain covers

In an Anthropic-hosted environment, a block applies when Claude runs a command such as `curl` in the sandbox and that command sends a request through [Agent Proxy](/docs/claude-tag/concepts/agent-identity#agent-proxy). It covers those requests in the [channels the bundle applies to](/docs/claude-tag/admins/attach-to-scope#choose-where-a-bundle-applies) while Claude works under [its own identity](/docs/claude-tag/concepts/agent-identity#agent-access). A block doesn't cover every request. For example, blocks don't govern [web search](#web-search-vs-network-requests). For stronger control over a host, also leave it out of the [environment's network access setting](#broad-web-access-through-the-environment).

### Broad web access through the environment

Domain entries allow hosts one at a time. For a channel whose work needs more of the web, the environment setting grants broader access. An [environment](/docs/claude-tag/concepts/glossary#environment) is the sandboxed compute configuration the channel's sessions run in, and it carries its own network access setting. In an Anthropic-hosted environment, pages Claude opens with its built-in [fetch tool](/docs/claude-tag/concepts/agent-identity#web-search-vs-network-requests) follow that setting.

A new environment's network access level is **Limited access**, which allows a [documented set of package registries and developer hosts](https://code.claude.com/docs/en/cloud-environments#default-allowed-domains). A channel can already reach hosts like `pypi.org` and `registry.npmjs.org` with no domain entry.

> [!NOTE]
>
> Where Claude runs with [channel-only access](/docs/claude-tag/admins/restrict-access#how-channel-only-works), such as in a [Slack Connect channel](/docs/claude-tag/admins/restrict-access#what-access-claude-has-in-a-slack-connect-channel), the environment you set on a scope doesn't apply.

To give a workspace or channel broader access, create an organization-shared environment with a more permissive network access level. A session runs on one environment, so copy what the work still needs, such as the setup script and environment variables, from the current environment into the new one. Then set the new environment on the workspace's or channel's page, under **Advanced > Sessions > Environment**, as described in [Configure the environment for a scope](/docs/claude-tag/admins/customize#configure-the-environment-for-a-scope). Choose the new environment's network access by what the work needs to reach:

* **Any domain**: select **Full**, which the environment list shows as **Full access**. See [Network access in the Claude Code docs](https://code.claude.com/docs/en/cloud-environments#network-access) for the other levels.
* **Specific hosts**: [list the hosts](https://code.claude.com/docs/en/cloud-environments#allow-specific-domains) in the new environment's network access setting.

Environment changes reach new threads, and a change to an existing environment reaches [every channel that runs on it](/docs/claude-tag/admins/customize#which-environment-a-channel%E2%80%99s-sessions-use).
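
Because a session runs on one environment, a new environment replaces the old one instead of adding to it. This sketch shows what goes missing when you skip the copy step. The `Environment` class, its fields, and the sample values are hypothetical, not a Claude Tag API.

```python
from dataclasses import dataclass, replace


@dataclass(frozen=True)
class Environment:
    """Hypothetical model of an environment's settings."""

    name: str
    network: str = "Limited access"
    setup_script: str = ""
    variables: tuple = ()  # (name, value) pairs


# Assumption: sample setup script and variable for illustration only.
current = Environment("team", setup_script="pip install pandas", variables=(("REGION", "eu"),))

# Created from scratch: broader network access, but nothing carries over.
blank = Environment("team-web", network="Full access")

# Copied first: the setup script and variables survive the change.
copied = replace(current, name="team-web", network="Full access")

print(repr(blank.setup_script))   # ''
print(repr(copied.setup_script))  # 'pip install pandas'
```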

### Allow all hosts

To allow every host for requests that go through [Agent Proxy](/docs/claude-tag/concepts/agent-identity#agent-proxy), enter `*` alone as the **Domain** in the **Add a domain** dialog. A `*` entry needs ports assigned. It admits a request to any host, with no credential attached, when the request uses one of those ports and a method the entry allows. A new entry is **Read-only** until you select **All methods** or **Custom** under **Advanced**, as [Add a domain](#add-a-domain) describes.

With `*` active:

* Allowed requests to hosts that no connector covers go through with no credential attached.
* Requests to a federated connection's hosts [can also go through with no credential](/docs/claude-tag/admins/federated-access/troubleshooting#requests-from-claude-arrive-with-no-token).
* A `*` entry never carries a credential, and a connector's credential still travels only to its [allowed websites](#set-allowed-websites).
* Private and internal network addresses and cloud metadata endpoints remain blocked in an Anthropic-hosted environment.
* A [self-hosted Agent Proxy](https://code.claude.com/docs/en/self-hosted-agent-proxy-reference#cloud-services-and-refused-address-ranges) refuses session requests to link-local and known cloud metadata addresses, but it does connect to private address ranges. Before you add `*` for sessions behind that proxy, see [Hosts that sessions reach through the self-hosted Agent Proxy](https://code.claude.com/docs/en/self-hosted-agent-proxy-setup#hosts-that-sessions-reach-through-the-agent-proxy).
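
The address rules above differ by hosting model, which this sketch makes visible. The `star_admits` helper is hypothetical, and using Python's `is_link_local` and `is_private` as stand-ins for the refused ranges is an assumption. It doesn't model metadata addresses outside the link-local range.

```python
import ipaddress

READ_ONLY = frozenset({"GET", "HEAD", "OPTIONS"})


def star_admits(method, address, port, self_hosted, ports=frozenset({443}), methods=READ_ONLY):
    """Hypothetical check for a request under a `*` entry, by destination address."""
    if port not in ports or method not in methods:
        return False
    ip = ipaddress.ip_address(address)
    if ip.is_link_local:
        # Refused in both models; 169.254.169.254 falls in this range.
        return False
    # Assumption: is_private approximates "private and internal" addresses.
    return self_hosted or not ip.is_private


print(star_admits("GET", "1.1.1.1", 443, self_hosted=False))          # True
print(star_admits("GET", "10.0.0.5", 443, self_hosted=False))         # False
print(star_admits("GET", "10.0.0.5", 443, self_hosted=True))          # True
print(star_admits("GET", "169.254.169.254", 443, self_hosted=True))   # False
```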

### Web search vs. network requests

Web search needs no domain entry, connector, or environment setting. It's [Anthropic's built-in web search tool](https://platform.claude.com/docs/en/agents-and-tools/tool-use/web-search-tool), and searches run on Anthropic's servers rather than in the channel's sandbox, so none of those settings apply.

Opening a page isn't part of the search. A search returns content from the pages it matches, which Claude reads and cites. Fetching a URL from the sandbox is a network request, and the host has to be allowed. Claude can answer from a page that search surfaced yet report that it can't open the same link.

If the work needs Claude to open and read pages rather than answer from search results, allow the hosts that serve those pages. In an Anthropic-hosted environment, give the channel an [environment that allows the hosts](#broad-web-access-through-the-environment). You can also check [which settings apply to pages Claude opens with its built-in fetch tool](/docs/claude-tag/concepts/agent-identity#web-search-vs-network-requests).
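
In an Anthropic-hosted environment, the setting that matters depends on how Claude makes the request. This is a minimal sketch of that split, with hypothetical names throughout. It assumes exact hostnames and ignores connectors, blocked domains, ports, and methods.

```python
def can_reach(kind, host, environment_hosts, domain_entries):
    """Hypothetical model of which setting governs each kind of request."""
    if kind == "web_search":
        # Runs on Anthropic's servers, outside the sandbox.
        return True
    if kind == "fetch_tool":
        # Follows the environment only; domain entries and blocks don't apply.
        return host in environment_hosts
    if kind == "sandbox_command":
        # Goes through Agent Proxy.
        return host in environment_hosts or host in domain_entries
    raise ValueError(f"unknown request kind: {kind}")


# Assumption: the host has a domain entry but isn't in the environment's list.
ENV, ENTRIES = {"pypi.org"}, {"docs.example.com"}

for kind in ("web_search", "fetch_tool", "sandbox_command"):
    print(kind, can_reach(kind, "docs.example.com", ENV, ENTRIES))
# web_search True
# fetch_tool False
# sandbox_command True
```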

## Attach plugins

A plugin is a packaged set of skills: reusable instructions for working with a specific tool or following a specific process. Add a plugin wherever its connector applies, so the credential arrives with directions for using it.

A Datadog API key, for example, makes the API reachable, and a Datadog plugin tells Claude which endpoints answer which questions. Sessions in the channels where you add a plugin pick it up automatically.

Where you add a plugin decides where it applies:

* **All of Slack**: under **Claude's access**, select the **Skills and plugins** tab, click **Add**, pick the plugin or skill, and click **Add**. To limit it afterward, open its page from the same tab and use **Assign access**.
* **Wherever a bundle applies**: on the bundle's page, under **What's in it**, click **Add** and choose **Plugin**.
* **One workspace or channel**: on that place's page, under **Claude's access**, click **Add** and select **Plugin** or **Skill**, then pick the plugin or skill in the dialog and click **Add**. The dialog lists the plugins and skills already on the **Skills and plugins** tab. An Owner can also search the rest of your organization's library from the dialog, and so can a [Claude Tag admin](/docs/claude-tag/admins/restrict-access#delegate-claude-tag-administration) whose [custom role](https://claude.ai/admin-settings/roles) sets **Libraries** to **Can view** or **Can manage**. Enter the plugin's or skill's name in the search box and look under **More from your organization's library**.
* **Along with a connector**: when a connect form shows a checkbox to include the service's plugin, leave it selected to add that plugin with the credential.
* **By a channel member**: a member can ask Claude to add a plugin available to your organization, in the channel or from the channel's [Configure page](/docs/claude-tag/users/good-habits#configure-claude-for-a-channel), unless **Channel member edits** is set to **Block**; see [Restrict who can set channel instructions](/docs/claude-tag/admins/attach-to-scope#restrict-who-can-set-channel-instructions). Claude proposes the change and adds the plugin only after someone in that channel selects **Confirm**.

Anthropic provides plugins for common tools and processes, and you can add your own from a [skills repository](/docs/claude-tag/admins/skills-repo). To give Claude organization-wide skills, package them as a plugin. Adding a plugin to your organization's library on claude.ai makes it available to Claude but doesn't activate it; the plugin takes effect only where you add it in one of the ways above.

Adding or removing plugins and skills applies to new threads only. A thread already running keeps the set it began with; start a fresh thread to pick up changes. See [What survives between replies](/docs/claude-tag/concepts/how-it-works#what-survives-between-replies).
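
One way to picture this is that a thread takes a snapshot of its channel's plugins when it starts. In this sketch, the `start_thread` helper, the scope labels, and the plugin names are hypothetical, and treating a channel's plugins as the union across its scopes is an assumption.

```python
def start_thread(channel_scopes, assignments):
    """Hypothetical: return the fixed set of plugins a new thread begins with."""
    # Assumption: a plugin applies when it shares any scope with the channel.
    return frozenset(
        plugin for plugin, scopes in assignments.items() if scopes & channel_scopes
    )


SCOPES = {"slack", "workspace:eng", "channel:oncall"}
assignments = {
    "datadog": {"channel:oncall"},
    "release-notes": set(),  # in the library, but not added anywhere yet
}

old_thread = start_thread(SCOPES, assignments)
assignments["release-notes"].add("workspace:eng")  # an admin adds the plugin
new_thread = start_thread(SCOPES, assignments)

print(sorted(old_thread))  # ['datadog']
print(sorted(new_thread))  # ['datadog', 'release-notes']
```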

Claude can't publish a new skill version from inside a thread; that update happens in admin settings.

### Code review with the Security Guidance plugin

Anthropic's **Security Guidance** [plugin](https://code.claude.com/docs/en/plugins) has Claude review the code it writes. When the plugin is on in a channel, it warns Claude about risky patterns as Claude edits files. It also reviews the code changes in the session's repository when Claude commits, pushes, or finishes a reply, checking for vulnerabilities such as injection, cross-site scripting, and hardcoded secrets. Claude addresses the findings or reports them in the thread.

**Security Guidance** is off by default. Add it on the **Skills and plugins** tab or a bundle's page, and new threads in the channels it covers pick it up. The plugin flags problems and suggests fixes; it doesn't block a commit or a push. To require review before code merges, use your repository's branch protection and required checks.

## Verify the connector saved

After you add a connector, check the following:

* The connector appears on the **Claude's connectors** tab, under **Services** or **Custom hosts**.
* On the connector's page, the **Access from** table lists each credential with the hosts it's sent to, and its **Used at** column shows where it applies.
* A credential marked **Not enabled** is stored, but no allow rule sends it yet, so Claude can't use it. To let Claude reach its hosts with the credential, click **Enable** beside it and confirm.
* A credential that a teammate submitted through a setup link is marked **Approval needed**. It waits on the **Requests** tab of [**Notifications** or **Home**](https://claude.ai/admin-settings/notifications?tab=requests) in admin settings until you review and approve it.
* New threads pick up new connectors on their own, and a connector that uses a key or token works in a thread that started before you added it.

## Related resources

* [Set a spend limit](/docs/claude-tag/admins/set-spend-limit): fund usage so the connectors you just added can run
* [Configure GitHub access](/docs/claude-tag/admins/configure-github): repository access, managed through the Claude GitHub App
* [How agent identity works](/docs/claude-tag/concepts/agent-identity#agent-proxy): how Agent Proxy attaches the credentials you just added