# Configure per-channel access
Source: https://claude.com/docs/claude-tag/admins/attach-to-scope

Choose which Slack workspaces and channels a Claude Tag bundle applies to, attach bundles to channels by name, and see how access stacks when bundles overlap.

A bundle applies at one of three levels, called scopes, and each has its own page on the **Channels** tab under **Claude's access** at [`claude.ai/admin-settings/claude-tag`](https://claude.ai/admin-settings/claude-tag). The **Slack** page covers every connected workspace and channel, a workspace's page covers the channels in that workspace, and a channel's page covers one channel. Bundles inherit downward through those scopes, and when more than one credential covers a request, Claude uses the one from the narrowest scope.

An Owner in your Claude organization, or a [Claude Tag admin](/docs/claude-tag/admins/restrict-access#delegate-claude-tag-administration), can choose where a bundle applies. Attaching a bundle to channels by name needs an Owner.

This page assumes you have already [paired a workspace](/docs/claude-tag/admins/setup-overview#pair-your-slack-workspace) and [created a bundle](/docs/claude-tag/admins/add-connections).

## How scopes inherit

Bundles stack downward. A channel gets whatever applies on the **Slack** page, plus its workspace, plus anything added to the channel itself.

![Nested boxes. The outermost box is the Slack scope: a bundle attached here is the baseline every channel gets. Inside it, two examples. Outside the workspace box, a channel called another-team in a different workspace gets only the baseline. Inside the workspace box, which adds an optional bundle for channels inside it, two channel boxes: a public channel called general, with no channel bundle, gets the baseline plus the workspace bundle; a private channel, marked with a lock, with its own channel bundle, gets all three, the baseline, workspace, and channel bundles.](https://mintcdn.com/claude-ai/RSTtvSydy0FU_pcP/images/claude-tag/diagrams/scope-inheritance.svg?fit=max\&auto=format\&n=RSTtvSydy0FU_pcP\&q=85\&s=7a225f1cefadc49cd6efaaf093f0b041)

| Scope | What it covers | Access |
| :- | :- | :- |
| **Slack** | Every connected Slack workspace and channel | The baseline set every channel gets |
| Workspace | All channels in one Slack workspace | Inherits **Slack**, plus workspace-level bundles |
| Channel | A single Slack channel, public or private | Inherits **Slack** and the workspace, plus channel-level bundles |

Removal follows the same stacking. Removing a bundle from a channel takes away only what was added at that channel, and bundles on the workspace or on **Slack** still apply there.
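
One way to picture the stacking is as a set union over the three scopes. This is a minimal sketch, not a Claude Tag API: the function, the dictionaries, and every workspace and bundle name are hypothetical, as is the channel name `secops`.

```python
# Hypothetical model of bundle inheritance; the names are made up.
slack_bundles = {"baseline"}
workspace_bundles = {"acme": {"eng-tools"}}
channel_bundles = {("acme", "secops"): {"incident-creds"}}


def effective_bundles(workspace: str, channel: str) -> set[str]:
    """Return the union of the Slack, workspace, and channel bundles."""
    return (
        slack_bundles
        | workspace_bundles.get(workspace, set())
        | channel_bundles.get((workspace, channel), set())
    )


print(sorted(effective_bundles("other", "another-team")))  # ['baseline']
print(sorted(effective_bundles("acme", "general")))  # ['baseline', 'eng-tools']
print(sorted(effective_bundles("acme", "secops")))
# ['baseline', 'eng-tools', 'incident-creds']

# Removing the channel's own bundle leaves the inherited ones in place.
channel_bundles[("acme", "secops")].discard("incident-creds")
print(sorted(effective_bundles("acme", "secops")))  # ['baseline', 'eng-tools']
```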

Memory is also scoped, but differently. There is no organization-wide memory, and each channel keeps its own notes. Workspace notes saved from public channels are read across the workspace. A private channel reads the workspace notes but writes only to its own store. See [What Claude Tag remembers](/docs/claude-tag/users/memory).
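
The read and write sides of memory can be sketched separately. The function and the store labels are hypothetical, and the sketch assumes a public channel can write to both its own notes and the workspace notes.

```python
# Hypothetical model of memory scoping; store labels are illustrative only.
def memory_access(channel: str, is_private: bool) -> tuple[set[str], set[str]]:
    """Return (stores the channel reads, stores the channel writes)."""
    own = f"channel:{channel}"
    reads = {own, "workspace"}  # no organization-wide store exists
    # Assumption: public channels write to their own and the workspace notes.
    writes = {own} if is_private else {own, "workspace"}
    return reads, writes


reads, writes = memory_access("secops", is_private=True)
print(sorted(reads))   # ['channel:secops', 'workspace']
print(sorted(writes))  # ['channel:secops']
```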

One-to-one DMs from members who have connected a Claude account run under the member's own claude.ai account. See [how DMs work in this model](/docs/claude-tag/concepts/agent-identity#direct-message-channels). A [DM from a member who hasn't connected a Claude account](/docs/claude-tag/admins/restrict-access#access-in-a-direct-message-from-a-member-without-a-claude-account) can use bundles. A [group DM](/docs/claude-tag/admins/restrict-access#group-dms) gets the bundles on the workspace's page and on the **Slack** page.

## Choose where a bundle applies

A bundle applies nowhere until you add places to it. A place is one of the three scopes (**Slack**, a workspace, or a channel) or a [group of channels matched by name](#attach-a-bundle-to-channels-by-name). You can add a place from either side:

* **From the bundle's page**: on the **Bundles** tab, open the bundle. Under **Where it applies**, turn on the switch for **Slack** or for a workspace, or select **Add place**, pick a channel under **Where**, and select **Add**. Then select **Save changes**.
* **From a workspace's or channel's page**: on the **Channels** tab, open the page, select **Add** under **Claude's access**, choose **Bundle**, and pick the bundle.

To stop a bundle applying somewhere, open the bundle's page and turn off that place's switch under **Where it applies**. For a workspace or channel, you can instead choose **Remove from bundle** from its row menu. Then select **Save changes**.

You can also remove a bundle on a workspace's or channel's own page if the bundle was added to that place directly, whichever page it was added from. Under **Claude's access**, open the bundle's row menu and select **Remove from** followed by the place's name. The bundle comes off at once.

A change to where a bundle applies takes full effect in new threads only. A thread already running keeps the skills, plugins, and custom instructions it started with. A connector added after a thread started still works there if you ask Claude to use the service by name. Test with a new top-level thread after making the change. See [What survives between replies](/docs/claude-tag/concepts/how-it-works#what-survives-between-replies).

At the channel's top level, outside any thread, Claude works from a single long-lived channel session. After a configuration change, Claude replaces that session on the next channel message, so top-level replies pick up the change from then on.
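
The timing can be modeled as each session taking a snapshot of the configuration when it starts. This is a simplified sketch with hypothetical `Session` and `Channel` classes. It tracks only instructions and leaves out connectors, which can work in a running thread.

```python
from dataclasses import dataclass


@dataclass(frozen=True)
class Session:
    """Hypothetical session: keeps the instructions it started with."""
    instructions: str


class Channel:
    """Hypothetical channel with one long-lived top-level session."""

    def __init__(self, instructions: str) -> None:
        self.instructions = instructions
        self.top_level = Session(instructions)
        self.config_changed = False

    def change_config(self, instructions: str) -> None:
        # Existing sessions are not modified.
        self.instructions = instructions
        self.config_changed = True

    def new_thread(self) -> Session:
        # A new thread snapshots the current configuration.
        return Session(self.instructions)

    def on_channel_message(self) -> Session:
        # The top-level session is replaced on the first message after a change.
        if self.config_changed:
            self.top_level = Session(self.instructions)
            self.config_changed = False
        return self.top_level


channel = Channel("v1")
running = channel.new_thread()
channel.change_config("v2")
print(running.instructions)                       # v1
print(channel.new_thread().instructions)          # v2
print(channel.top_level.instructions)             # v1
print(channel.on_channel_message().instructions)  # v2
```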

### Attach to a workspace

While a bundle is off for **Slack**, every paired workspace is listed under **Where it applies** on the bundle's page. Turn on the workspace's switch and select **Save changes**, or open the workspace's page on the **Channels** tab and add the bundle with **Add > Bundle** under **Claude's access**. To add another workspace, [pair it](/docs/claude-tag/admins/setup-overview#pair-your-slack-workspace) first.

### Attach to a channel

Channels Claude was added to appear on the **Channels** tab automatically, each listed under its workspace. To give one of these channels access beyond the workspace baseline, open its page and add bundles with **Add > Bundle** under **Claude's access**. A channel row shows the name an admin gave the channel's page, the channel's name in Slack, or the raw channel ID.

To find a channel, use the search field on the **Channels** tab. It matches channel names and channel IDs (pasting a channel link copied from Slack also works), and searching a workspace's name shows that workspace's channels.

Sharing a channel changes which bundles apply there:

* **Shared across workspaces in your Enterprise Grid**: bundles on the channel or its workspace don't apply. See [Channels shared across workspaces in your Enterprise Grid](/docs/claude-tag/admins/restrict-access#channels-shared-across-workspaces-in-your-enterprise-grid) for what Claude does there instead.
* **Shared with another company through Slack Connect**: once Claude is [turned on in the channel](/docs/claude-tag/admins/restrict-access#slack-connect-channels), bundles attached directly to the channel apply there, including ones you attached before the channel was shared. Claude can use their connectors for the other company's people in the channel too. [What access Claude has in a Slack Connect channel](/docs/claude-tag/admins/restrict-access#what-access-claude-has-in-a-slack-connect-channel) covers which bundles reach that channel and which don't.

> [!WARNING]
>
> A bundle attached to a public channel grants its access to anyone who joins that channel. In most Slack workspaces, anyone can join a public channel, so the channel's join policy becomes the effective access control for whatever the bundle grants. Keep elevated credentials in private channels.

#### Set up a channel before Claude joins

A channel Claude isn't in yet has no page. To set up a public channel before Claude joins it, type at least two characters of its name in the search field. Public channels without a page are listed under **Channels Claude isn't in**. Select **Add Claude here** to create the channel's page, then add bundles to it. Selecting **Add Claude here** doesn't add Claude to the channel, so the page's settings apply only once someone adds Claude to the channel in Slack. For a private channel, add Claude to the channel in Slack, and its page appears on the **Channels** tab.

## Attach a bundle to channels by name

A channel rule attaches a bundle to every channel whose name matches a pattern, so you don't have to attach it channel by channel. Adding or removing a bundle on a pattern, or editing the patterns themselves, needs an Owner of your Claude organization.

### Add a channel rule

You can add a rule in any of three places under **Claude's access** at [`claude.ai/admin-settings/claude-tag`](https://claude.ai/admin-settings/claude-tag):

* **The Channels tab**: select **Add**, then **Add a channel rule…**. In the dialog, choose all workspaces or one workspace under **Applies to**, enter the **Channel name pattern**, pick the **Bundle**, and select **Add**. The rule's page opens.
* **The Auto-join channels table**: on the **Advanced** tab of the **Slack** page or of a workspace's page, find **Auto-join channels** under **Channels**. Each row is one channel-name pattern. Select **Add bundle** on the pattern's row and pick the bundle. If the pattern isn't listed yet, add it with **Add pattern** first.
* **The bundle's page**: under **Where it applies**, select **Add place** and type a pattern, such as `inc-*`, under **Where**. Select the **Create channel group** option for that pattern, choose the workspace under **Applies to** if you have more than one, and select **Add**. The rule saves at once and covers that one workspace.

Whichever way you add it, the pattern is also an [auto-join pattern](/docs/claude-tag/admins/restrict-access#block-or-auto-join-channels-by-name), so Claude starts joining matching public channels when they're created or renamed. After adding or changing a rule, test with a new thread in a matching channel.

For example, if your incident channel names start with `inc-`, add a channel rule for `inc-*` with your incident-response bundle. Claude then joins each new public incident channel and has the bundle's access there.

### What a channel rule covers

A channel rule grants its bundle under these conditions:

* **Workspaces**: a rule for all workspaces, or on the **Slack** page, covers matching channels in every connected workspace. A rule on one workspace covers only that workspace's matching channels.
* **Channels Claude is already in**: the rule grants the bundle in every matching channel within its scope that Claude is in, including channels Claude was invited to before the rule existed.
* **Joining channels**: only the auto-join patterns, or an invite, add Claude to a channel. The rule itself doesn't.
* **Blocked patterns**: a channel whose name matches a [blocked pattern](/docs/claude-tag/admins/restrict-access#block-or-auto-join-channels-by-name) stays off-limits even when a rule matches it, except in [some Enterprise Grid setups](/docs/claude-tag/admins/restrict-access#blocked-patterns-on-an-enterprise-grid).
* **Channel names, not channel IDs**: a rule matches a channel by its name, not its channel ID. After a channel is renamed, it gets the bundles of rules that match the new name and loses what rules matching only the old name gave it. As with other access changes, this takes full effect in new threads.
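
These conditions can be sketched as one check per channel. The `Rule` class, the function, and the sample names are hypothetical. Python's `fnmatch.fnmatchcase` stands in for the real pattern matcher, and the Enterprise Grid exception for blocked patterns is left out.

```python
from dataclasses import dataclass
from fnmatch import fnmatchcase
from typing import Optional


@dataclass(frozen=True)
class Rule:
    """Hypothetical channel rule; workspace=None means all workspaces."""
    workspace: Optional[str]
    pattern: str
    bundle: str


def rule_bundles(rules: list[Rule], blocked: list[str], workspace: str,
                 name: str, claude_in_channel: bool) -> set[str]:
    """Return the bundles that rules grant to a channel with this name."""
    if not claude_in_channel:
        return set()  # a rule grants access but doesn't add Claude
    if any(fnmatchcase(name, pattern) for pattern in blocked):
        return set()  # blocked names stay off-limits
    # Assumption: fnmatchcase approximates the real `*` and `?` matching.
    return {
        rule.bundle
        for rule in rules
        if rule.workspace in (None, workspace) and fnmatchcase(name, rule.pattern)
    }


rules = [Rule(None, "inc-*", "incident-response"), Rule("acme", "team-*", "wiki")]
blocked = ["*-legal"]

print(rule_bundles(rules, blocked, "acme", "inc-42", True))     # {'incident-response'}
print(rule_bundles(rules, blocked, "acme", "inc-legal", True))  # set()
# Renaming inc-42 to team-postmortem swaps which rule matches.
print(rule_bundles(rules, blocked, "acme", "team-postmortem", True))  # {'wiki'}
```

The function takes the channel's name and never its ID, which is why a rename is enough to change the result.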

A rule's pattern has its own constraints:

* **Pattern syntax**: a rule's pattern follows the same syntax as the other [channel name patterns](/docs/claude-tag/admins/restrict-access#block-or-auto-join-channels-by-name). It's lowercase, `*` matches any run of characters, and `?` matches exactly one.
* **Number of rules**: each scope holds up to 50 channel rules, and a rule with more than one bundle counts once for each bundle.
* **Organization patterns**: on a workspace's page, the **Auto-join channels** table also lists the organization's patterns, marked **Org-wide**. You can attach a bundle to an **Org-wide** pattern from the workspace's table, and that rule covers only the workspace's matching channels. You edit the pattern itself on the **Slack** page.
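
To try a pattern or count rules against the limit before you save, you could approximate both locally. This sketch translates a pattern into a regular expression. The helper names and sample rules are hypothetical, and it assumes `*` can also match zero characters.

```python
import re

MAX_RULES_PER_SCOPE = 50


def matches(pattern: str, name: str) -> bool:
    """Hypothetical matcher: `*` is any run of characters, `?` is exactly one."""
    # Assumption: `*` also matches an empty run.
    regex = "".join(
        ".*" if ch == "*" else "." if ch == "?" else re.escape(ch)
        for ch in pattern
    )
    return re.fullmatch(regex, name) is not None


def rule_count(rules: dict[str, list[str]]) -> int:
    """Count each (pattern, bundle) pair once toward the scope's limit."""
    return sum(len(bundles) for bundles in rules.values())


print(matches("team-?", "team-a"))   # True
print(matches("team-?", "team-ab"))  # False

scope_rules = {"inc-*": ["incident-response", "pager"], "team-?": ["wiki"]}
print(rule_count(scope_rules))                        # 3
print(MAX_RULES_PER_SCOPE - rule_count(scope_rules))  # 47
```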

> [!WARNING]
>
> A channel rule grants its bundle in every matching channel Claude is in, now or in the future, and anyone who can rename a channel can move it into or out of a pattern. Renaming a channel into a pattern also lets Claude use the bundle's [federated connections](/docs/claude-tag/admins/federated-access/overview) there, unless the channel includes a guest or is shared outside its workspace. Keep elevated credentials out of broad patterns, and add a [blocked channel pattern](/docs/claude-tag/admins/restrict-access#block-or-auto-join-channels-by-name) for name shapes that should never carry access. A blocked channel stays off-limits whatever rules match it, except in [some Enterprise Grid setups](/docs/claude-tag/admins/restrict-access#blocked-patterns-on-an-enterprise-grid).

### Set the environment for channels by name

A channel rule can also choose the [self-hosted environment](https://code.claude.com/docs/en/self-hosted-environments) Claude runs in. For example, a rule for `inc-*` can start sessions in your incident channels on runners inside your network while your other channels stay on the environment they already use. Only an Owner of your Claude organization can set or change a rule's environment.

Before you choose one, check the matching channels for [routines](/docs/claude-tag/concepts/glossary#routine) that Claude created in Slack. Their runs can't start a new session on a rule's environment, so they wait, and Claude doesn't post a notice.

1. On the **Channels** tab under **Claude's access** at [`claude.ai/admin-settings/claude-tag`](https://claude.ai/admin-settings/claude-tag), open the rule's page. If you don't have a rule yet, select **Add**, then **Add a channel rule…**, and fill in the pattern and the bundle. That dialog has the same **Environment** field.
2. In **Environment**, choose a self-hosted environment. On the rule's page, your choice saves as soon as you pick it.
3. Start a new thread in a matching channel. To confirm which environment the channel uses, open the channel's page and find **Environment** under **Sessions** on its **Advanced** tab. When a rule sets it, the line under it reads "Currently" followed by the environment's name and the rule's pattern. In a Slack Connect channel, or one where Claude runs with channel-only access, this line can name the rule even though sessions there don't use it.

To stop using the environment, choose **Inherit** on the rule's page.

If you can't choose an environment on a rule, check these requirements:

* **Bundle**: the rule needs at least one bundle. Removing the rule's last bundle from any page, or deleting the rule, also removes its environment. To swap bundles, add the new one first.
* **Environment access**: the environment must be self-hosted and open to every member of your organization.
* **Pattern**: the pattern needs at least one character that isn't a wildcard. To cover every channel that no rule or setting of its own covers, [set the environment on the workspace or on the **Slack** page](/docs/claude-tag/admins/customize#configure-the-environment-for-a-scope) instead.

Include the separator when you write a prefix pattern. `inc-*` matches `inc-1234`, while `inc*` also matches `incoming-leads`.
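
The three requirements and the separator advice can be written as a quick checklist. The `unmet_requirements` function and its parameters are hypothetical, and Python's `fnmatch.fnmatchcase` stands in for the real pattern matcher.

```python
from fnmatch import fnmatchcase


def unmet_requirements(pattern: str, bundles: list[str],
                       self_hosted: bool, open_to_all_members: bool) -> list[str]:
    """Hypothetical check: list the requirements a rule's environment fails."""
    unmet = []
    if not bundles:
        unmet.append("bundle")
    if not (self_hosted and open_to_all_members):
        unmet.append("environment access")
    if all(ch in "*?" for ch in pattern):
        unmet.append("pattern")  # needs at least one non-wildcard character
    return unmet


print(unmet_requirements("inc-*", ["incident-response"], True, True))  # []
print(unmet_requirements("*", [], True, True))  # ['bundle', 'pattern']

# Assumption: fnmatchcase approximates the real matching for these names.
for pattern in ("inc-*", "inc*"):
    names = ["inc-1234", "incoming-leads"]
    print(pattern, [n for n in names if fnmatchcase(n, pattern)])
# inc-* ['inc-1234']
# inc* ['inc-1234', 'incoming-leads']
```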

> [!WARNING]
>
> Anyone who can create or rename a channel can make its name match the pattern, and Claude's new sessions in that channel can then start on your runners. Choose an environment that any channel the rule covers could safely use, which for a rule for all workspaces means channels in every connected workspace. Give each session [its own fresh container or VM](/docs/claude-tag/admins/customize#create-the-environment-and-choose-it-on-a-scope), so that one channel's sessions can't read another's transcripts and memory.

#### Which sessions use an environment set by name

A rule's environment applies to new sessions in matching channels. Sessions already running keep the environment they started on. After a channel is renamed, its new sessions follow the rules that match the new name.

A routine that Claude created in Slack can't start a new session on a rule's environment, so its run waits. Any other [routine](/docs/claude-tag/concepts/glossary#routine) in a matching channel uses the rule's environment unless the routine has its own.

These conversations don't use a rule's environment, and Claude doesn't post a notice when it skips the rule:

* Slack Connect channels
* Direct messages and group DMs
* Channels where Claude runs with [channel-only access](/docs/claude-tag/admins/restrict-access#how-channel-only-works) because a guest is present

A channel's own **Environment** setting takes priority over any rule. For a public code channel (a Slack channel dedicated to one piece of work), so does the setting of the channel it was started from. A rule also doesn't replace a workspace or **Slack** page environment that's limited to some members or has been deleted. [Which environment a channel's sessions use](/docs/claude-tag/admins/customize#which-environment-a-channel%E2%80%99s-sessions-use) has the full order.

When several rules match a channel, a rule on its workspace is used before a rule for all workspaces. Within the same scope, Claude uses the rule whose pattern has the most characters that aren't wildcards.
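
The choice between several matching rules can be sketched as picking a maximum on two keys: scope first, then non-wildcard characters. The class, function, and environment names are hypothetical, and `fnmatch.fnmatchcase` stands in for the real matcher. The sketch assumes no higher-priority setting applies and that every rule passed in sets an environment.

```python
from dataclasses import dataclass
from fnmatch import fnmatchcase
from typing import Optional


@dataclass(frozen=True)
class EnvRule:
    """Hypothetical rule with an environment; workspace=None means all workspaces."""
    workspace: Optional[str]
    pattern: str
    environment: str


def literal_chars(pattern: str) -> int:
    """Count the characters that aren't wildcards."""
    return sum(ch not in "*?" for ch in pattern)


def pick_environment(rules: list[EnvRule], workspace: str, name: str) -> Optional[str]:
    # Assumption: no channel-level or other higher-priority setting applies.
    matching = [
        r for r in rules
        if r.workspace in (None, workspace) and fnmatchcase(name, r.pattern)
    ]
    # Workspace rules rank first, then the pattern with more literal characters.
    best = max(
        matching,
        key=lambda r: (r.workspace is not None, literal_chars(r.pattern)),
        default=None,
    )
    return best.environment if best else None


rules = [
    EnvRule(None, "inc-sev1-*", "env-a"),
    EnvRule("acme", "inc-*", "env-b"),
    EnvRule("acme", "inc-db-*", "env-c"),
]
print(pick_environment(rules, "acme", "inc-sev1-42"))   # env-b
print(pick_environment(rules, "acme", "inc-db-7"))      # env-c
print(pick_environment(rules, "other", "inc-sev1-42"))  # env-a
print(pick_environment(rules, "acme", "general"))       # None
```

In the first call, the shorter `inc-*` pattern wins because its rule is on the workspace. The number of characters that aren't wildcards only decides between rules in the same scope.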

If the rule's environment is later deleted or limited to some members, new sessions can't start in the channels that use it, and the rule's page shows a warning. Choose another environment or **Inherit** to fix it.

Connectors in the rule's bundles might not work in a self-hosted environment. A [self-hosted Agent Proxy](https://code.claude.com/docs/en/self-hosted-agent-proxy) lets sessions on your runners use the connectors it supports. Federated connections need an Anthropic-hosted environment, so Claude can't use them there even with the proxy. See [the limits of federated access](/docs/claude-tag/admins/federated-access/limits).

### Where rule-attached bundles appear

Each channel rule is listed on the **Channels** tab, and its row opens the rule's page. The rule's page lists its bundles, with **Add bundle** for an Owner, and its **Matching channels** section lists the channels on the **Channels** tab whose names match the pattern. To delete the rule, an Owner chooses **Delete rule** from the page's **⋮** menu.

A channel's own page lists the bundles a rule attaches there as rows in its **Claude's access** table, alongside bundles added to the channel directly. A channel doesn't take rules of its own. To change which bundles a rule attaches, edit the rule. Rules for all workspaces and rules on the channel's workspace apply together.

## Add a single connector, repository, plugin, or skill

To give a place one item without going through a bundle, open the **Slack** page or a workspace's or channel's page from the **Channels** tab, select **Add** under **Claude's access**, and choose **Connector**, **Repository**, **Plugin**, or **Skill**. The dialog opens on that kind's tab, and its **Connectors**, **Plugins**, **Skills**, and **Repositories** tabs switch between kinds. To let Claude reach a host without a credential in that place, choose **Domain** from the same menu, as [Add a domain](/docs/claude-tag/admins/add-connections#add-a-domain) describes.

The dialog's **Connectors** tab lists the connectors already on the **Claude's connectors** tab of **Claude's access**, and below them, under **Connect new**, services you can connect for that place; see [Add a connector](/docs/claude-tag/admins/add-connections#add-a-connection). A credential connected from a workspace's or channel's page is added only to that place, and one connected from the **Slack** page applies everywhere.

The dialog's **Plugins** and **Skills** tabs list the plugins and skills already on the **Skills and plugins** tab of **Claude's access**. On a workspace's or channel's page, an Owner can also search the rest of your organization's library from the dialog. For the steps and the role a Claude Tag admin needs, see [Attach plugins](/docs/claude-tag/admins/add-connections#attach-plugins).

### Check or remove what a place has

The **Claude's access** table lists every connector, plugin, skill, and repository that reaches the place. A bundle from the **Bundles** tab that reaches the place has a row of its own, with the items it brings listed beneath it. The **Inheritance** column says where each bundle, and each item outside a bundle, comes from.

Some items are removed on that page, and others elsewhere:

* **A plugin, skill, or domain whose row reads Added here**: use the row's menu.
* **A connector**: the row has no menu. Select the row to open the connector's page, and change where it applies under **Assign access**.
* **A repository**: the row has no menu. [Configure GitHub access](/docs/claude-tag/admins/configure-github) covers where a repository applies.

## Precedence when bundles overlap

A channel sees the **union** of every bundle that applies at the channel itself, its workspace, and **Slack**. Narrower scopes don't replace wider ones; they add to them. Within that union, fixed rules decide which credential and which instructions apply.

### Which credential wins

When two bundles each carry a credential for the same host:

* The credential from the **narrowest scope** is used: channel beats workspace, which beats **Slack**.
* That order applies only to requests a credential covers. A credential can be limited to [certain paths or HTTP methods](/docs/claude-tag/admins/add-connections#restrict-by-path-or-method) on a host. For any other request to that host, Claude uses the next credential that covers the request, in the same order. To keep a channel on one credential for a host, attach credentials for that host only at the channel's own scope.
* Within the same scope, the order isn't admin-configurable. Avoid attaching overlapping credentials at the same scope; if you can't predict which key acts, neither can a security review.
* There is no fallback after a failure. If the winning credential gets a `401` or `403`, Claude does not retry with the next one.
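
These rules amount to walking the scopes from narrowest to widest and stopping at the first credential that covers the request. In this sketch the `Credential` class and the sample host and names are hypothetical, and path limits are left out. It raises an error on a same-scope overlap rather than guess at an order, which is a choice of the sketch and not Claude's behavior.

```python
from dataclasses import dataclass
from typing import Optional

SCOPES = ("channel", "workspace", "slack")  # narrowest first


@dataclass(frozen=True)
class Credential:
    """Hypothetical credential with optional method limits."""
    name: str
    scope: str
    host: str
    methods: Optional[frozenset[str]] = None  # None means every method

    def covers(self, method: str, host: str) -> bool:
        return (
            host == self.host
            and (self.methods is None or method in self.methods)
        )


def pick_credential(creds: list[Credential], method: str,
                    host: str) -> Optional[Credential]:
    """Choose from the request alone; the response status plays no part."""
    for scope in SCOPES:
        covering = [c for c in creds if c.scope == scope and c.covers(method, host)]
        if len(covering) > 1:
            raise ValueError(f"overlapping credentials at {scope} scope")
        if covering:
            return covering[0]
    return None


creds = [
    Credential("channel-read", "channel", "api.example.com", methods=frozenset({"GET"})),
    Credential("slack-wide", "slack", "api.example.com"),
]
print(pick_credential(creds, "GET", "api.example.com").name)   # channel-read
print(pick_credential(creds, "POST", "api.example.com").name)  # slack-wide
```

The second call shows the risk: a `GET`-only channel credential doesn't stop writes when a wider scope has a credential for the same host.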

### Allowed and blocked domains

When a [block](/docs/claude-tag/admins/add-connections#block-a-domain) and an allow for the same domain both apply to a channel, the scopes they apply at decide the result:

| Where the domain is blocked | Where it's allowed | Result |
| :- | :- | :- |
| A channel, its workspace, or **Slack** | The same scope, by a domain entry or a connector | [Agent Proxy](/docs/claude-tag/concepts/agent-identity#agent-proxy) blocks the requests it receives that the block covers |
| A narrower scope, such as the channel | A wider scope, such as **Slack** | Agent Proxy blocks the requests it receives that the block covers |
| A wider scope, such as **Slack** | A narrower scope, such as the channel, by a domain entry or a connector | Agent Proxy forwards the requests that the narrower scope allows |
| A channel, its workspace, or **Slack** | Only the [environment's network access setting](/docs/claude-tag/admins/add-connections#broad-web-access-through-the-environment) | Agent Proxy blocks the requests it receives that the block covers |

To keep a domain blocked across Slack, also check that no workspace or channel allows it. A `*` domain entry there allows it too, and so does a connector whose [allowed websites](/docs/claude-tag/admins/add-connections#set-allowed-websites) include it.
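
The table can be read as one walk from the narrowest scope outward, with a block checked before an allow at each scope. This is a sketch with hypothetical names. It assumes exact host matching plus a `*` allow entry, and it treats a connector's allowed websites as ordinary allow entries.

```python
SCOPES = ("channel", "workspace", "slack")  # narrowest first


def decide(host: str, blocks: dict[str, set[str]], allows: dict[str, set[str]]) -> str:
    """Hypothetical model of how Agent Proxy weighs blocks against allows."""
    for scope in SCOPES:
        if host in blocks.get(scope, set()):
            return "block"  # a block beats an allow at the same scope
        allowed = allows.get(scope, set())
        # Assumption: hosts match exactly, and "*" allows any host.
        if host in allowed or "*" in allowed:
            return "forward"
    return "no scope entry"  # no scope blocks or allows this host


host = "example.com"
print(decide(host, {"slack": {host}}, {"slack": {host}}))      # block
print(decide(host, {"channel": {host}}, {"slack": {host}}))    # block
print(decide(host, {"slack": {host}}, {"channel": {host}}))    # forward
print(decide(host, {"slack": {host}}, {"workspace": {"*"}}))   # forward
# Allowed only by the environment: no scope allows it, so the block stands.
print(decide(host, {"slack": {host}}, {}))                     # block
```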

In an Anthropic-hosted environment, pages Claude opens with its built-in [fetch tool](/docs/claude-tag/concepts/agent-identity#web-search-vs-network-requests) follow the [environment's network access setting](/docs/claude-tag/admins/add-connections#broad-web-access-through-the-environment), and a block doesn't apply to them. To keep that tool from opening a blocked host, see [Block a domain](/docs/claude-tag/admins/add-connections#block-a-domain).

For how a [self-hosted Agent Proxy](/docs/claude-tag/concepts/security-and-data#what-a-self-hosted-agent-proxy-sends-to-anthropic) handles a request, see [Path of a session's request through the self-hosted Agent Proxy](https://code.claude.com/docs/en/self-hosted-agent-proxy#path-of-a-session%E2%80%99s-request-through-the-agent-proxy).

### Repositories and plugins

Repository grants and plugins from every bundle that applies are combined as a union; a channel gets every repo and plugin from any bundle in its chain. To see what applies to a channel, open its page from the **Channels** tab. Its **Claude's access** table lists everything that applies there, inherited items included, as [Add a single connector, repository, plugin, or skill](#add-a-single-connector-repository-plugin-or-skill) describes.

### Custom instructions

Per-scope custom instructions are **concatenated**, **Slack** first, then workspace, then channel. A channel's instructions add to, rather than replace, what's set above it. To write them, see [Add custom instructions](#add-custom-instructions).
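
A minimal sketch of that ordering follows. The function name and the sample text are hypothetical.

```python
def combined_instructions(slack: str, workspace: str, channel: str) -> list[str]:
    """Hypothetical ordering: widest scope first, narrowest last."""
    return [slack, workspace, channel]


parts = combined_instructions(
    slack="Reply in English.",
    workspace="Keep replies short.",
    channel="File bugs in the team tracker.",
)
for part in parts:
    print(part)
# Reply in English.
# Keep replies short.
# File bugs in the team tracker.
```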

## Set and restrict custom instructions

[Add custom instructions](#add-custom-instructions) on a scope's page, check the [other instruction layers](#instruction-layers) that apply in the same channel, and [restrict who can edit a channel's instructions](#restrict-who-can-set-channel-instructions).

### Add custom instructions

Each scope can carry custom instructions, which are standing guidance Claude reads in every session there, like team conventions or where to file tickets. The field is on the **General** tab of each scope's page on the **Channels** tab. It's labeled **Slack instructions** on the **Slack** page, and **Workspace instructions** or **Channel instructions** on a workspace's or channel's page. The field doesn't save as you type, so save your edit from the bar that appears under it.

Channel members reach the same field for the channel scope through the **Configure** page, linked in the footer of any Claude reply in the channel, without going through admin settings. Both entry points write the same instructions, so a change from either place is visible in the other.

#### Instruction format

The field is plain text, inserted as written; there is no include or template syntax, and `{{include:...}}` is passed through literally. To give Claude a repository's `CLAUDE.md`, [grant the repository](/docs/claude-tag/admins/configure-github#grant-repository-access) and name it in the request; its `CLAUDE.md` loads after the clone completes.

#### What Claude reads in a channel

What Claude reads in a channel is the concatenated custom instructions of its scope chain, the instructions of each bundle that applies there, and the `CLAUDE.md` of any repository it clones. Projects in claude.ai don't apply here; Claude doesn't read a Project's instructions or knowledge in Slack, and a channel can't be pointed at a Project.

#### When a new instruction applies

A new instruction applies to sessions started after you save it. Claude reads it in every new thread right away, keeps the old text in a thread that's already running, and picks it up at the channel's top level on the next channel message, when it replaces the channel's session (see [Choose where a bundle applies](#attach-the-bundle)). Claude doesn't read a channel's instructions in another channel or in a DM. To confirm what a session is reading, start a new thread and ask Claude to repeat its admin instructions.

### Instruction layers

The table lists the kinds of standing instruction that can apply in a channel and who writes each.

| Layer | Who writes it | Where |
| :- | :- | :- |
| Custom instructions | Owner for any scope; [Claude Tag admin](/docs/claude-tag/admins/restrict-access#delegate-claude-tag-administration) for workspace and channel scopes; channel members and [channel managers](/docs/claude-tag/admins/restrict-access#delegate-channel-setup-to-channel-managers) for the channel scope, unless members are [restricted](#restrict-who-can-set-channel-instructions) | The instructions field on a scope's page in admin settings, or the **Configure** link in any reply footer for the channel scope |
| Bundle instructions | An Owner or a [Claude Tag admin](/docs/claude-tag/admins/restrict-access#delegate-claude-tag-administration) | The **Instructions** section of the bundle's page. They apply wherever the bundle applies |
| Channel memory | Anyone in the channel | By telling Claude to remember |
| Task prompt | The requester | The message itself |

Channel members can shape how Claude responds in their channel through memory, but they can't change which credentials or repositories it has; that's bundle configuration. See [who controls what](/docs/claude-tag/admins/customize) for the full split.

Custom instructions are read ahead of the conversation and take priority in practice, but they're guidance, not an enforced guardrail. Don't rely on them to block actions; use access controls for that.

### Restrict who can set channel instructions

By default, anyone in a channel who is also a member of your Claude organization can edit that channel's instructions from the **Configure** link in Claude's reply footer. The **Channel member edits** setting controls this. It's under **Channels** on the **Advanced** tab of the **Slack** page and of each workspace's and channel's page.

| Option | Effect |
| :- | :- |
| **Inherit** | Follow the parent scope's setting |
| **Allow** | Members can edit channel instructions from the Configure link |
| **Block** | Members can't change channel instructions, the channel's default model, or its [**How Claude participates**](/docs/claude-tag/users/when-claude-responds#turn-automatic-replies-on-or-off) setting |

A chain of scopes that all inherit resolves to **Allow**. Set **Block** on a workspace's page or on the **Slack** page to lock channel instructions across every channel beneath it. A [channel manager](/docs/claude-tag/admins/restrict-access#delegate-channel-setup-to-channel-managers) can still edit instructions, change the default model, and change **How Claude participates** from the Configure page in a channel assigned to them when **Block** is set.
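
The way **Inherit** resolves can be sketched as a walk up the scope chain. The function names are hypothetical. **Block** on a workspace's page or on the **Slack** page locks channel instructions across every channel beneath it.

```python
def resolve_member_edits(channel: str, workspace: str, slack: str) -> str:
    """Hypothetical resolution of the Channel member edits setting."""
    # Block on a workspace or on Slack locks every channel beneath it.
    for setting in (channel, workspace, slack):
        if setting == "Block":
            return setting
    return "Allow"  # a chain that all inherits resolves to Allow


def can_edit_instructions(resolved: str, manages_this_channel: bool) -> bool:
    """A channel manager can edit their assigned channel even under Block."""
    return manages_this_channel or resolved == "Allow"


print(resolve_member_edits("Inherit", "Inherit", "Inherit"))  # Allow
locked = resolve_member_edits("Inherit", "Block", "Inherit")
print(locked)                                                    # Block
print(can_edit_instructions(locked, manages_this_channel=False))  # False
print(can_edit_instructions(locked, manages_this_channel=True))   # True
```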

## Verify the bundle is live

* The bundle's page lists the new place under **Where it applies**, and the place's page lists the bundle as a row in its **Claude's access** table.
* A test task in a new thread, in a channel where the bundle applies, uses the bundle's connectors, and the action appears in the connected service's audit log under your service account.

Repeat the steps in [Choose where a bundle applies](#attach-the-bundle) for any other workspaces and channels that need the bundle's access.

## Related resources

* [Getting started for users](/docs/claude-tag/users/getting-started): what your team does once the bundle is live
* [Restrict where Claude Tag operates](/docs/claude-tag/admins/restrict-access): narrow where it responds