# Attribute costs to users
Source: https://claude.com/docs/claude-tag/admins/attribute-costs

Pull channel spend per Slack user from the Usage and Cost Analytics API for showback or chargeback reporting, and see how Claude's work is attributed to people.

You can pull Claude Tag channel spend broken out by the Slack user Claude did the work for. The [Usage and Cost Analytics API](https://platform.claude.com/docs/en/manage-claude/usage-cost-analytics-api) reports your organization's spend, and grouping its [cost endpoint](https://platform.claude.com/docs/en/api/beta/organization/analytics/cost/list) by `claude_tag_user_id` returns one row per attributed Slack user in each time bucket. Use the rows to attribute spend to people or departments for showback and chargeback reporting.

The Analytics API is available to organizations on a Claude Enterprise plan. To call it, you need an API key with the `read:analytics` scope. Only your organization's primary owner can create that key, at [`claude.ai/admin-settings/api-access`](https://claude.ai/admin-settings/api-access). See [Get access to the Claude Enterprise Analytics API](https://platform.claude.com/docs/en/manage-claude/analytics-api#get-access-to-the-claude-enterprise-analytics-api) for the steps.

The [analytics page](https://claude.ai/analytics/claude-tag) in claude.ai shows spend by channel and by kind of work, not by user. For spend by user, use the cost endpoint.

## Get spend per user

Call `GET /v1/organizations/analytics/cost` with `claude_tag_user_id` in `group_by[]`. The endpoint is in beta, so send the `anthropic-beta: analytics-usage-cost-2026-08-24` header on every request. This example requests one week of spend, one row per user per day:

```bash
# --globoff stops curl from reading the [] in parameter names as a URL glob.
# ANALYTICS_API_KEY must hold a key with the read:analytics scope.
curl --globoff "https://api.anthropic.com/v1/organizations/analytics/cost?\
starting_at=2026-09-01T00:00:00Z&\
ending_at=2026-09-08T00:00:00Z&\
group_by[]=claude_tag_user_id&\
time_bucket_width=1d&\
products[]=claude-tag&\
limit=1000" \
  --header "anthropic-version: 2023-06-01" \
  --header "anthropic-beta: analytics-usage-cost-2026-08-24" \
  --header "x-api-key: $ANALYTICS_API_KEY"
```

`products[]=claude-tag` limits the report to Claude's usage in Slack, such as work in channels and in [DMs from members who haven't connected a Claude account](/docs/claude-tag/admins/restrict-access#direct-messages-from-members-without-a-claude-account). One-to-one DMs from members who have connected a Claude account bill to the sender's own seat, but they are also reported under `claude-tag`, so this filter includes them.

Each row's `group.claude_tag_user_id` is a Slack user ID such as `U0123ABCDEF`, not a claude.ai user ID. The value can be null, which means the row holds spend with no attributed user. [How costs map to users](#how-costs-map-to-users) lists those cases.

When a response has `has_more` set to `true`, repeat the request with its `next_page` value as the `page` parameter until you have every row. For the full parameters and response schema, see the [cost endpoint reference](https://platform.claude.com/docs/en/api/beta/organization/analytics/cost/list), which also covers grouping by `slack_channel_id` and `claude_tag_category`.
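
The pagination loop might look like the minimal sketch below. The `fetch_page` and `fetch_all_pages` helpers are hypothetical names, and the sketch assumes `has_more` and `next_page` each appear once per response and that `next_page` is a string with no escaped quotes.

```bash
# Hypothetical helper: fetch one page. $1 is the page token (empty for the first page).
fetch_page() {
  local token="$1"
  set --
  if [ -n "$token" ]; then
    set -- --data-urlencode "page=$token"
  fi
  # --get sends the --data-urlencode pairs as the query string.
  curl --silent --show-error --fail --get \
    "https://api.anthropic.com/v1/organizations/analytics/cost" \
    --data-urlencode "starting_at=2026-09-01T00:00:00Z" \
    --data-urlencode "ending_at=2026-09-08T00:00:00Z" \
    --data-urlencode "group_by[]=claude_tag_user_id" \
    --data-urlencode "time_bucket_width=1d" \
    --data-urlencode "products[]=claude-tag" \
    --data-urlencode "limit=1000" \
    --header "anthropic-version: 2023-06-01" \
    --header "anthropic-beta: analytics-usage-cost-2026-08-24" \
    --header "x-api-key: $ANALYTICS_API_KEY" \
    "$@"
}

# Hypothetical helper: print every page, one JSON document per line.
fetch_all_pages() {
  local token="" body=""
  while true; do
    body="$(fetch_page "$token")" || return 1
    body="$(printf '%s' "$body" | tr -d '\n')"
    printf '%s\n' "$body"

    # Stop once has_more is no longer true.
    printf '%s\n' "$body" |
      grep -Eq '"has_more"[[:space:]]*:[[:space:]]*true' || return 0

    # Assumption: next_page is a plain JSON string with no escaped quotes.
    token="$(printf '%s\n' "$body" |
      sed -n 's/.*"next_page"[[:space:]]*:[[:space:]]*"\([^"]*\)".*/\1/p')"
    if [ -z "$token" ]; then
      echo "has_more is true but next_page is missing" >&2
      return 1
    fi
  done
}
```

Run `fetch_all_pages > pages.jsonl` to save every page to a file. The sketch matches the two fields with `grep` and `sed` to avoid extra dependencies; a JSON parser such as `jq` is more robust for production use.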

> [!WARNING]
>
> Use `/v1/organizations/analytics/cost` for per-user spend, because `/v1/organizations/analytics/cost_report` can omit users at larger organizations. The `cost_report` endpoint keeps only the top 100 combinations in each time bucket and gives no warning about the rest.
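
If you already have a `cost_report` export, one rough check is to flag every time bucket that reached 100 rows, since those buckets may be missing users. This sketch assumes you have flattened the export to tab-separated lines with the bucket label in the first column. That layout, the `flag_capped_buckets` helper, and the sample rows are hypothetical.

```bash
# Hypothetical helper. Assumed stdin layout: bucket<TAB>anything else, one line per row.
# Prints each bucket whose row count reached the 100-combination cap.
flag_capped_buckets() {
  awk -F '\t' -v cap=100 '
    { rows[$1]++ }
    END { for (b in rows) if (rows[b] >= cap) print b }
  ' | sort
}

# Made-up rows: 100 in the first bucket, one in the second.
{
  for i in $(seq 1 100); do printf '2026-09-01\tU%03d\n' "$i"; done
  printf '2026-09-02\tU001\n'
} | flag_capped_buckets
# prints: 2026-09-01
```

A flagged bucket isn't proof of missing rows, because it could have exactly 100 combinations. Pull that period again from the cost endpoint to confirm.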

## How costs map to users

Each piece of channel spend is attributed to at most one Slack user, by these rules:

* **Work someone asked for goes to the person who asked.** Spend for each of Claude's replies goes to the member whose message Claude was responding to, so when several people address Claude in one thread, the spend is split across them.
* **Work Claude picks up on its own goes to a person in the thread where it did the work.** That person is the member whose message Claude acted on, if there is one. Otherwise it is whoever brought Claude into the thread by mentioning it, or, if no one did, the person who started the thread.
* **Scheduled routines go to the person who set the routine up.**
* **The null row collects spend with no attributable person.** Examples include:
  * the [channel session's](/docs/claude-tag/concepts/how-it-works#lifecycle-of-a-request) own work, which is `monitoring` spend
  * work Claude started on its own in a thread started by Claude, another app, or a bot, which is `proactive` spend
  * a routine whose creator can't be identified
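
The rules above can be sketched as a lookup, which may help when you explain why a row landed on a given person. This is one reading of the rules, not how the API computes attribution. The `attributed_user` helper, the `requested`, `picked_up`, and `routine` labels, and the user IDs are hypothetical.

```bash
# Hypothetical helper: attributed_user KIND ACTED_ON MENTIONER STARTER CREATOR
# Pass "" for any person who doesn't exist. STARTER is "" when
# Claude, another app, or a bot started the thread.
attributed_user() {
  local kind="$1" acted_on="${2:-}" mentioner="${3:-}" starter="${4:-}" creator="${5:-}"
  local user=""
  case "$kind" in
    requested)  user="$acted_on" ;;                            # member Claude replied to
    picked_up)  user="${acted_on:-${mentioner:-$starter}}" ;;  # first non-empty value wins
    routine)    user="$creator" ;;                             # person who set it up
    monitoring) user="" ;;                                     # channel session's own work
    *) echo "unknown kind: $kind" >&2; return 1 ;;
  esac
  # No attributable person means the spend goes to the null row.
  echo "${user:-null}"
}

attributed_user requested U_ANA "" "" ""     # prints: U_ANA
attributed_user picked_up "" U_BEN U_CAM ""  # prints: U_BEN
attributed_user picked_up "" "" "" ""        # prints: null
attributed_user routine "" "" "" U_DEE       # prints: U_DEE
```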

Because some spend lands in the null row, the rows with a user ID can sum to less than your Claude Tag total.
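
To see how much spend has no attributed user, you can sum the null rows separately. This minimal sketch assumes you have flattened the response to tab-separated lines of user ID and amount, with the literal `null` for unattributed rows. The `split_spend` helper and the sample amounts are hypothetical; check the cost endpoint reference for the amount field's name and unit.

```bash
# Hypothetical helper. Assumed stdin layout: user_id<TAB>amount, "null" for no user.
split_spend() {
  awk -F '\t' '
    $1 == "null" { unattributed += $2; next }
    { attributed += $2 }
    END {
      printf "attributed=%.2f unattributed=%.2f total=%.2f\n",
        attributed, unattributed, attributed + unattributed
    }
  '
}

# Made-up rows: two users and one null row.
printf 'U0123ABCDEF\t12.50\nU0456GHIJKL\t7.25\nnull\t3.00\n' | split_spend
# prints: attributed=19.75 unattributed=3.00 total=22.75
```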

Per-user attribution doesn't change billing. Channel work still bills to your organization's usage balance, not to any user's seat. See [Set a spend limit](/docs/claude-tag/admins/set-spend-limit) for the billing split.
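
Because billing stays the same, showback or chargeback is a report you build from the rows. One way to sketch a department rollup is to join the rows against your own Slack user to department mapping. The `spend_by_department` helper, both tab-separated file layouts, and the sample data are hypothetical.

```bash
# Hypothetical helper: spend_by_department MAP_FILE ROWS_FILE
# Assumed layouts: MAP_FILE is user_id<TAB>department,
#                  ROWS_FILE is user_id<TAB>amount ("null" for no user).
spend_by_department() {
  awk -F '\t' '
    FILENAME == ARGV[1] { dept[$1] = $2; next }              # load the mapping
    $1 == "null" { total["(unattributed)"] += $2; next }     # keep null spend separate
    { d = ($1 in dept) ? dept[$1] : "(unmapped)"; total[d] += $2 }
    END { for (d in total) printf "%s\t%.2f\n", d, total[d] }
  ' "$1" "$2" | LC_ALL=C sort
}

# Made-up input files in a temporary directory.
demo_dir="$(mktemp -d)"
printf 'U0123ABCDEF\tEngineering\nU0456GHIJKL\tSales\n' > "$demo_dir/map.tsv"
printf 'U0123ABCDEF\t12.50\nU0123ABCDEF\t4.00\nU0456GHIJKL\t7.25\nU0789MNOPQR\t1.10\nnull\t3.00\n' \
  > "$demo_dir/rows.tsv"

# Prints one department<TAB>total line per group, sorted by name.
spend_by_department "$demo_dir/map.tsv" "$demo_dir/rows.tsv"
rm -r "$demo_dir"
```

Keeping `(unattributed)` and `(unmapped)` as their own lines makes the department totals add up to the sum of the rows. Rows filtered with `products[]=claude-tag` also include one-to-one DMs that bill to a member's own seat, so decide how to treat that spend before you charge a department.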

## Related resources

* [Get cost by dimension](https://platform.claude.com/docs/en/api/beta/organization/analytics/cost/list): the cost endpoint's parameters, response schema, and limits
* [Usage and Cost Analytics API](https://platform.claude.com/docs/en/manage-claude/usage-cost-analytics-api): the beta header, data freshness, and moving from `cost_report`
* [Analytics APIs](https://platform.claude.com/docs/en/manage-claude/analytics-api): key setup, data freshness, and pagination
* [Set a spend limit](/docs/claude-tag/admins/set-spend-limit): what bills to the organization's balance versus a user's seat