# Review what Claude Tag has done
Source: https://claude.com/docs/claude-tag/admins/audit

Claude Tag actions appear under its own service accounts in each connected tool's audit log. See what the Activity page covers, how to trace an action to its source, and where each connected tool keeps logs.

Use this page to review what Claude Tag is doing across your organization: which routines are scheduled, what memory it has saved, and where to find records of its actions.

The **Activity** page is available to Owners of your Claude organization. Each of the other audit trails described here is visible to anyone with access to the place where that trail is kept.

Claude Tag activity is auditable in these places:

* **[The Activity page](#what-the-activity-page-lists)** in admin settings, with tabs for scheduled work, memory, and network events
* **Memory files** for each workspace, and for each channel that has memory of its own, where you can review what Claude has saved. To view them, open the workspace's or channel's page from the **Channels** tab under **Claude's access**, then choose **View memory files** from its **⋯** menu, if the menu lists it
* **[Attribution on each action](#trace-an-action-to-its-source)** Claude takes in a connected tool
* **[The audit logs of each connected service](#trace-an-action-to-its-source)**, where its actions appear under the service account you provisioned
* **[Session transcripts](#read-claude-tag-session-transcripts)**, which you read through the Compliance API on the Enterprise plan

## What the Activity page lists

To open the **Activity** page, go to [`claude.ai/admin-settings/claude-tag/audit`](https://claude.ai/admin-settings/claude-tag/audit), or select **Claude Tag** in the admin settings sidebar and then **Activity** under it. The page has these tabs:

| Tab | What it shows |
| :- | :- |
| **Scheduled work** | The routines set up in channels across your organization. The tab has a **Scope** filter, and each row has a **⋮** menu with actions such as **View details**, **Pause** or **Resume**, and **Delete**. |
| **Memory** | Each scope's memory files, where you can read what Claude has saved for that workspace or channel. Owners can also edit or delete entries there. |
| **Network events** | A best-effort hourly JSON export of the outbound requests Claude made through [Agent Proxy](/docs/claude-tag/concepts/agent-identity#agent-proxy). Some Git and MCP traffic isn't included, and [other requests can be missing](#what-the-network-events-export-can-miss). Select a date and hour to download. |

For each routine on the **Scheduled work** tab, the **View details** dialog shows **Created by** (the member who set it up). There is no per-action log of every task and who requested it. To follow up on one action, see [Trace an action to its source](#trace-an-action-to-its-source).
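
Because the **Network events** tab exports one date and hour at a time, a review window usually spans several downloads. The following minimal sketch lists the slots to select for a window. The helper `export_hours` and the sample times are hypothetical.

```python
from datetime import datetime, timedelta


def export_hours(start: datetime, end: datetime) -> list[tuple[str, int]]:
    """Hypothetical helper: list each (date, hour) slot from start to end, inclusive."""
    # Round the start down to the top of its hour so a partial hour is included.
    slot = start.replace(minute=0, second=0, microsecond=0)

    slots = []
    while slot <= end:
        slots.append((slot.date().isoformat(), slot.hour))
        slot += timedelta(hours=1)
    return slots


# Hypothetical review window that crosses midnight.
window = export_hours(
    datetime(2025, 3, 4, 22, 40),
    datetime(2025, 3, 5, 0, 10),
)
print(window)  # [('2025-03-04', 22), ('2025-03-04', 23), ('2025-03-05', 0)]
```

Here a 90-minute window needs three downloads, because it touches three clock hours.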

### What the network events export can miss

The export on the [**Activity** page's](https://claude.ai/admin-settings/claude-tag/audit) **Network events** tab is best effort. A request can go through without an entry in the export, so a missing entry doesn't prove that Claude never made the request.

When a [self-hosted Agent Proxy](/docs/claude-tag/concepts/security-and-data#what-a-self-hosted-agent-proxy-sends-to-anthropic) forwards a request itself, the entry records Anthropic's answer to the proxy. It doesn't record that the proxy sent the request, so it has no response status. See [Network events from a self-hosted Agent Proxy](/docs/claude-tag/concepts/data-lifecycle#network-events-from-a-self-hosted-agent-proxy).

To find out whether Claude made a request to a connected service, check [that service's audit log](#trace-an-action-to-its-source) as well as the export. On the Enterprise plan with the [Compliance API](https://platform.claude.com/docs/en/manage-claude/compliance-api-access) enabled, also check the [session's transcript](#read-claude-tag-session-transcripts), which includes Claude's tool calls and their results.
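
One way to combine these checks is sketched here: a match in any source counts as a record, while a miss in the export alone settles nothing. The function `assess`, its parameters, and its result labels are hypothetical, and counting only export entries that have a response status is an assumption of this sketch.

```python
from typing import Optional


def assess(
    export_entry_with_status: bool,
    in_service_audit_log: Optional[bool] = None,
    in_transcript: Optional[bool] = None,
) -> str:
    """Hypothetical helper. None means that source hasn't been checked."""
    # Assumption: only an export entry with a response status counts as a record.
    if export_entry_with_status or in_service_audit_log or in_transcript:
        return "recorded"
    # The export is best effort, so a miss there needs a second source.
    if in_service_audit_log is None:
        return "inconclusive"
    # The transcript can stay None when the Compliance API isn't available.
    return "no record found"


print(assess(False))                              # inconclusive
print(assess(False, in_service_audit_log=True))   # recorded
print(assess(False, in_service_audit_log=False))  # no record found
```

The last label describes what the checked sources contain. It is not proof that the request never happened.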

## Read Claude Tag session transcripts

If your organization is on the Enterprise plan and has the [Compliance API](https://platform.claude.com/docs/en/manage-claude/compliance-api-access) enabled, you can [list Claude Tag sessions and read their transcripts](https://platform.claude.com/docs/en/manage-claude/compliance-sessions#retrieve-remote-sessions) through the API. A transcript includes the text of prompts, Claude's responses, and tool calls with their results.
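
After you retrieve a transcript, the tool calls and their results are often the part an audit needs. The following minimal sketch pairs them up. It makes no API call. The messages use the `text`, `tool_use`, and `tool_result` blocks from the Compliance API's session transcript documentation; the sample data, the tool names, and the helper `pair_tool_calls` are hypothetical.

```python
from typing import Optional

# Sample transcript messages: each has a role and a content array of blocks.
TRANSCRIPT = [
    {"role": "user", "content": [
        {"type": "text", "text": "Close the duplicate issues.", "truncated": False},
    ]},
    {"role": "assistant", "content": [
        {"type": "tool_use", "id": "c1", "name": "tracker.search", "input": "{}", "truncated": False},
    ]},
    {"role": "user", "content": [
        {"type": "tool_result", "tool_use_id": "c1", "name": "tracker.search", "is_error": False,
         "content": [{"type": "text", "text": "2 duplicates"}], "truncated": False},
    ]},
    {"role": "assistant", "content": [
        {"type": "tool_use", "id": "c2", "name": "tracker.close", "input": "{}", "truncated": False},
    ]},
    {"role": "assistant", "content": [
        {"type": "text", "text": "I found two duplicates.", "truncated": False},
    ]},
]


def pair_tool_calls(messages: list[dict]) -> list[tuple[str, Optional[str]]]:
    """Hypothetical helper: return (tool, result text) for each call, in order."""
    blocks = [b for m in messages for b in m["content"]]
    # Index the results by the ID of the call they answer.
    results = {
        b["tool_use_id"]: "".join(entry["text"] for entry in b["content"])
        for b in blocks
        if b["type"] == "tool_result"
    }
    # A call with no matching result is kept and paired with None.
    return [(b["name"], results.get(b["id"])) for b in blocks if b["type"] == "tool_use"]


calls = pair_tool_calls(TRANSCRIPT)
print(calls)  # [('tracker.search', '2 duplicates'), ('tracker.close', None)]
```

Keeping unmatched calls in the output makes it easy to spot the ones to confirm in the connected service's audit log.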

## Trace an action to its source

In channels, Claude acts as itself unless a task uses a member's [personal connectors](/docs/claude-tag/concepts/personal-connectors). Actions through a personal connector run with that member's permissions and are recorded under their name. Each action Claude takes as itself carries the service-account identity:

* **In Slack**, it posts as the Claude app, and its work happens in threads anyone in the channel can read.
* **On code**, commits and pull requests show the Claude GitHub App as the author, and each one links back to the Slack thread it came from.
* **In every other connected service**, actions appear under the service account you created for the connector.

The connector's service account is the general-purpose trail: because you provisioned the credential, the connected service's audit log shows Claude's actions under an account your security team already monitors.
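
In practice, following this trail means filtering the service's audit log by the service account. The following is a minimal sketch, assuming the service can export its log as CSV. The column names, account addresses, sample rows, and the helper `actions_by` are hypothetical, and each service defines its own format.

```python
import csv
import io

# Hypothetical service account created for the connector.
SERVICE_ACCOUNT = "svc-claude-tag@example.com"

# Hypothetical audit log export: CSV and these column names are assumptions.
AUDIT_CSV = """time,actor,action
2025-03-04T22:41:00Z,svc-claude-tag@example.com,issue.update
2025-03-04T22:43:00Z,dana@example.com,issue.comment
2025-03-04T22:50:00Z,svc-claude-tag@example.com,issue.close
"""


def actions_by(actor: str, csv_text: str) -> list[dict]:
    """Hypothetical helper: return the log rows recorded under one account."""
    rows = csv.DictReader(io.StringIO(csv_text))
    return [row for row in rows if row["actor"] == actor]


claude_rows = actions_by(SERVICE_ACCOUNT, AUDIT_CSV)
print([row["action"] for row in claude_rows])  # ['issue.update', 'issue.close']
```

This filter finds only the actions Claude took as itself. It leaves out anything done through a personal connector, because those rows carry the member's name.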

## See what's scheduled in a channel

Anyone in a channel can see its standing work. To list it, ask in the channel:

```text wrap theme={null}
@Claude what triggers do you have set up in this channel?
```

Claude lists the channel's scheduled jobs and watches, and anyone there can ask it to disable one.

Routines run with the channel's credentials, so the listing also tells you which standing work runs with that channel's permissions. See [proactivity](/docs/claude-tag/users/proactivity#manage-standing-work).
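
Since access follows the channel, you can work out which routines could reach a given service from two lists: the routines in each channel and the services each channel has credentials for. The following minimal sketch assumes you collected both lists by hand. The channel names, service names, routine names, and the helper `routines_with_access` are hypothetical.

```python
# Hypothetical data: the services each channel has credentials for.
CHANNEL_SERVICES = {
    "#support": {"tracker", "crm"},
    "#releases": {"tracker", "github"},
}

# Hypothetical data: (channel, routine) pairs copied from each channel's listing.
ROUTINES = [
    ("#support", "Daily ticket digest"),
    ("#releases", "Watch failed builds"),
]


def routines_with_access(service: str) -> list[str]:
    """Hypothetical helper: routines whose channel has credentials for the service."""
    return [
        f"{channel}: {routine}"
        for channel, routine in ROUTINES
        # A channel missing from the map is treated as having no credentials.
        if service in CHANNEL_SERVICES.get(channel, set())
    ]


print(routines_with_access("crm"))  # ['#support: Daily ticket digest']
```

The result shows which routines could use a service, not which ones did.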

## Related resources

* [How agent identity works](/docs/claude-tag/concepts/agent-identity): how attribution differs in channels and DMs
* [Restrict where Claude Tag operates](/docs/claude-tag/admins/restrict-access): the controls when an audit turns something up
* [Security and data handling](/docs/claude-tag/concepts/security-and-data): the model behind the trails