# Configure GitHub access
Source: https://claude.com/docs/claude-tag/admins/configure-github

Give Claude its own GitHub identity through the Claude GitHub App. This page covers linking your GitHub organization, granting repositories, and what Claude can do with GitHub Actions.

> [!TIP]
>
> Using GitLab instead of GitHub? See [Configure GitLab access](/docs/claude-tag/admins/configure-gitlab). GitLab uses a service-account token rather than an installed app.

Claude Tag gives Claude its own GitHub identity, the Claude GitHub App, so pull requests it opens from a channel or a DM are authored by Claude rather than by a person. You only need GitHub access if a team will hand Claude code work: branches, pull requests, review, or CI follow-up.

You link GitHub once for your Claude organization, then choose which repositories Claude can use in each workspace and channel.

## Link your GitHub organization

> [!NOTE]
>
> The person who completes the link must be both an **owner of the GitHub organization** and an **Owner in your Claude organization**. If you aren't a GitHub organization owner, click the **Not the GitHub owner? Send instructions** link in the **GitHub** section of [**Organization settings > Git providers**](https://claude.ai/admin-settings/source-control). In the dialog that opens, click **Copy message** to copy a request you can send to someone who is.

**1. Open the Git providers page**

Go to **Organization settings > Git providers** at [`claude.ai/admin-settings/source-control`](https://claude.ai/admin-settings/source-control). This page is shared with Claude Code; one connection serves both products. Until the Claude GitHub App is installed, you can also reach this page from Claude Tag admin settings. On the **Claude's connectors** tab under **Claude's access**, click **Add** and select **GitHub**.

**2. Connect GitHub**

Beside the **GitHub** heading, click **Connect** (the button reads **Add organization** once a GitHub account is connected) and complete the GitHub authorization. After authorizing, the table in the **GitHub** section lists the GitHub accounts the Claude GitHub App is installed on. The **Type** column reads **Organization** or **Personal**. In the **Status** column, an account already linked to your Claude organization shows **Connected**, and one that still needs linking shows **Not linked**.

**3. Link or install**

If your organization's row reads **Not linked**, select the **Link** button next to it. If it isn't listed at all, click **Add organization** beside the **GitHub** heading and complete the install on github.com; you're returned to this page with the organization's row showing **Connected**.

An organization can also be missing from the table because single sign-on (SSO) on GitHub hides it. A note under the table counts the organizations hidden that way. To make them appear, authorize the Claude app for those organizations on GitHub.

The **GitHub** section can also show these buttons and statuses:

* An **Enable GitHub integration** button under the table means the GitHub connector is off for your Claude organization, so no accounts are listed to link. Click it to turn the connector on.
* A disabled **Link** button means you can't link that account yet. The button's tooltip names the reason, such as not being an owner of that GitHub organization.
* A **Needs permissions** status means the installation has a pending request. **Review permissions** takes you to github.com to approve it.
* An **Authorize SSO** button in place of **Link** means your GitHub token isn't authorized for that organization's SSO. The button opens github.com so you can authorize it; link the account after you return.
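
The states in this section can be read as a short decision procedure. The sketch below is illustrative only: `AccountRow`, `next_step`, and their fields are hypothetical names, not a Claude API, and the order of the checks is an assumption.

```python
from dataclasses import dataclass


@dataclass
class AccountRow:
    """Hypothetical model of one account in the GitHub section's table."""
    listed: bool = True
    hidden_by_sso: bool = False
    status: str = "Not linked"   # "Connected", "Not linked", or "Needs permissions"
    button: str = "Link"         # "Link" or "Authorize SSO"
    button_enabled: bool = True


def next_step(row: AccountRow, connector_on: bool = True) -> str:
    """Return the action to take next (check order is an assumption)."""
    if not connector_on:
        return "Click Enable GitHub integration"
    if not row.listed:
        # A missing account is either hidden by SSO or not installed yet.
        if row.hidden_by_sso:
            return "Authorize the Claude app for the organization on GitHub"
        return "Click Add organization"
    if row.status == "Connected":
        return "Done"
    if row.status == "Needs permissions":
        return "Click Review permissions"
    if row.button == "Authorize SSO":
        return "Click Authorize SSO, then link after returning"
    if not row.button_enabled:
        return "Read the Link button's tooltip"
    return "Click Link"


print(next_step(AccountRow(status="Needs permissions")))
```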

## Grant repository access

The remaining steps are in Claude Tag admin settings, not GitHub's settings. Granting repositories requires the **Owner** role or the [**Claude Tag Admin** permission](/docs/claude-tag/admins/restrict-access#delegate-claude-tag-administration) in your Claude organization. A [channel manager](/docs/claude-tag/admins/restrict-access#delegate-channel-setup-to-channel-managers) can also add repositories to their own channel, limited to repositories their GitHub account is an admin of.
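
A minimal sketch of who can add a repository to a channel, assuming the rules above are the only ones that apply. `Member`, `can_add_repository`, and the sample channel and repository names are hypothetical.

```python
from dataclasses import dataclass, field


@dataclass
class Member:
    """Hypothetical model of a person in your Claude organization."""
    is_owner: bool = False
    is_claude_tag_admin: bool = False
    managed_channels: set = field(default_factory=set)
    github_admin_repos: set = field(default_factory=set)


def can_add_repository(member: Member, channel: str, repo: str) -> bool:
    # Owners and Claude Tag admins can grant repositories.
    if member.is_owner or member.is_claude_tag_admin:
        return True
    # A channel manager needs both: their own channel and GitHub admin on the repo.
    return channel in member.managed_channels and repo in member.github_admin_repos


# Hypothetical channel manager for #web who is a GitHub admin of acme/site.
manager = Member(managed_channels={"#web"}, github_admin_repos={"acme/site"})
print(can_add_repository(manager, "#web", "acme/site"))  # True
print(can_add_repository(manager, "#web", "acme/api"))   # False
```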

The GitHub page, a bundle's page, and a workspace's or channel's own page each offer the repositories the Claude GitHub App's installations reach, so you can grant a repository that no bundle holds yet. Pick repositories for each place on the GitHub page, or put them in a bundle to give a group of places the same set.

### Pick repositories for a workspace or channel

**1. Open the GitHub page**

Go to [**Organization settings > Claude Tag**](https://claude.ai/admin-settings/claude-tag). Under **Claude's access**, select the **Claude's connectors** tab and open **GitHub**.

**2. Find the place**

Under **Assign access**, find the row for the place where Claude should use the repositories: **Slack** for every workspace and channel, or a single workspace or channel. If the place isn't listed, click **Add place**, choose it under **Where**, and click **Add**.

**3. Pick the repositories**

In the place's **Access** column, click **Select access** (or the repositories already picked there), then select each repository Claude should use. Selecting **Every repository in** an account also covers repositories created in that account later, and asks you to confirm with **Connect all**. To attach a bundle that holds repositories instead, select it under **Bundles** in the same picker.

**4. Save the changes**

Click **Save changes**.

You can also add a repository from a workspace's or channel's own page. Open the page from the **Channels** tab. Under **Claude's access**, click **Add** and select **Repository**, then pick the repository on the **Repositories** tab and click **Add**.

### Grant repositories through a bundle

A [bundle](/docs/claude-tag/admins/add-connections#create-a-bundle)'s places decide which channels can use the repositories in it.

**1. Open a bundle**

Go to [**Organization settings > Claude Tag**](https://claude.ai/admin-settings/claude-tag). Under **Claude's access**, select the **Bundles** tab and open the bundle, or click **Add** to create one.

**2. Add repositories**

Under **What's in it**, click **Add** and choose **Repository**. In the dialog that opens, pick the **GitHub account** when more than one is linked, then search for a repository and select it. To grant every repository in the account's GitHub App installation, including ones added later, select the **Every repository in** option for that account. Click **Add**, and for the **Every repository in** option, confirm with **Connect all**. Before any GitHub account is linked, the dialog reads "Connect a GitHub account to your organization first."

**3. Choose where the bundle applies**

Under **Where it applies**, turn on the switch in the **Slack** row to apply the bundle in every workspace and channel, or in a workspace's row to apply it in that workspace. For a channel, click **Add place**, choose the channel under **Where**, and click **Add**. Then click **Save changes**.
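
One way to picture how a bundle's places decide access is the sketch below. It assumes that a bundle applied to a workspace also covers that workspace's channels, and that a channel gets the union of every bundle that applies to it. `Bundle`, `repos_for_channel`, and the sample names are hypothetical.

```python
from dataclasses import dataclass


@dataclass(frozen=True)
class Bundle:
    """Hypothetical model: what's in a bundle and where it applies."""
    repositories: frozenset
    places: frozenset  # "Slack", workspace names, or channel names


def repos_for_channel(bundles, workspace: str, channel: str) -> set:
    # Assumption: a workspace-level bundle reaches the workspace's channels.
    scopes = {"Slack", workspace, channel}
    repos = set()
    for bundle in bundles:
        if bundle.places & scopes:
            repos |= bundle.repositories
    return repos


# Hypothetical bundles and places.
bundles = [
    Bundle(frozenset({"acme/handbook"}), frozenset({"Slack"})),
    Bundle(frozenset({"acme/api"}), frozenset({"Engineering"})),
    Bundle(frozenset({"acme/site"}), frozenset({"#web"})),
]
print(sorted(repos_for_channel(bundles, "Engineering", "#backend")))
```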

### Grant a repository read-only

Set a repository to **Read-only** when Claude should read it but not change it. In a channel, the Claude GitHub App can then clone the repository and read its issues and pull requests, but it can't push, open pull requests, or comment. The level doesn't apply in one-to-one DMs from members who have connected a Claude account, because those run on [the member's own account](/docs/claude-tag/concepts/agent-identity#direct-message-channels).

A repository starts at **Read and write** the first time you grant it. The **Every repository in** option and repositories on a registered [GitHub Enterprise host](#github-enterprise) are always **Read and write**. For any other repository, an Owner or a Claude Tag admin sets the level in [**Organization settings > Claude Tag**](https://claude.ai/admin-settings/claude-tag), under **Claude's access**:

* **In a bundle**: open the bundle from the **Bundles** tab. To add a repository, click **Add** under **What's in it**, choose **Repository**, and select the repository. Select **Read-only** in the menu beside it, then click **Add**. To change a repository the bundle already holds, open the **⋮** menu on its row and select **Read-only**.
* **For a place on the GitHub page**: select the **Claude's connectors** tab and open **GitHub**. In the place's **Access** column, select the repository, select **Read-only** in the menu beside it, and click **Save changes**. To change a repository already picked there, clear it and click **Save changes**. Then select it again, select **Read-only** in the menu beside it, and click **Save changes**.

A **Read-only** level applies only where no other grant gives Claude write access to the repository. If another grant that applies to the channel gives the repository at **Read and write**, or covers it through **Every repository in**, the repository stays writable in that channel. To check which level applies in a channel, go to [**Claude's access > Channels**](https://claude.ai/admin-settings/claude-tag?access=channels) and open the channel's page. Its **Claude's access** table marks a repository **Read-only** when nothing that applies to the channel gives Claude write access to it.
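
The rule amounts to "any write grant wins". A minimal sketch, assuming you pass in only the grants that apply to the channel; `Grant`, `effective_level`, and the sample account and repository names are hypothetical, not a Claude API.

```python
from dataclasses import dataclass
from typing import Iterable, Optional

READ_ONLY = "Read-only"
READ_WRITE = "Read and write"


@dataclass(frozen=True)
class Grant:
    """Hypothetical model of one grant that applies to a channel."""
    account: str
    repo: Optional[str]            # None stands for "Every repository in" the account
    level: str = READ_WRITE        # a first grant starts at Read and write
    enterprise_host: bool = False  # True for a registered GitHub Enterprise host


def effective_level(grants: Iterable[Grant], account: str, repo: str) -> Optional[str]:
    """Return the level in the channel, or None if nothing grants the repository."""
    matching = [g for g in grants if g.account == account and g.repo in (None, repo)]
    if not matching:
        return None
    # Account-wide and Enterprise-host grants are always Read and write.
    writable = any(
        g.repo is None or g.enterprise_host or g.level == READ_WRITE for g in matching
    )
    return READ_WRITE if writable else READ_ONLY


read_only = Grant("acme", "api", READ_ONLY)
whole_account = Grant("acme", None)
print(effective_level([read_only], "acme", "api"))                 # Read-only
print(effective_level([read_only, whole_account], "acme", "api"))  # Read and write
```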

## Verify GitHub access

Use these checks to confirm the setup:

* The GitHub organization shows as **Connected** in the **GitHub** section at [`claude.ai/admin-settings/source-control`](https://claude.ai/admin-settings/source-control).
* On the **Claude's connectors** tab under **Claude's access**, select **GitHub**. Its page shows how many GitHub accounts the Claude GitHub App is installed on. Its **Access from** table lists each repository picked for a place and each repository a bundle holds. The **Set by** column reads **Here** for a repository picked for a place, or names the bundle that holds it, and **Used at** names where each one applies.
* For the end-to-end check, open a draft PR from a test channel; see [Verify the bundle is live](/docs/claude-tag/admins/attach-to-scope#verify-the-bundle-is-live).

### If Claude can't reach a repository

When Claude replies "That environment or repo isn't configured for Claude Code", or reports that GitHub returned a 403, check these in order.

| Check | Where |
| :- | :- |
| The GitHub organization that owns the repository shows **Connected** in the **GitHub** section | [`claude.ai/admin-settings/source-control`](https://claude.ai/admin-settings/source-control). An installation still waiting on a GitHub organization owner shows **Needs permissions**; **Review permissions** opens the approval on github.com. |
| The repository reaches the channel | In [**Organization settings > Claude Tag**](https://claude.ai/admin-settings/claude-tag), open the channel's page from the **Channels** tab under **Claude's access**, and look for the repository in its **Claude's access** table. A repository granted in a bundle that doesn't apply to the channel isn't reachable there. |
| If the 403 is on a push, pull request, or comment, the repository isn't marked **Read-only** | The **Claude's access** table on the channel's page. To let Claude write to the repository, select **Read and write** where you [set its level](#grant-a-repository-read-only). |

After granting a repository, start a fresh thread in the channel and name the repository in the first message.

A `403` that names a GitHub Actions operation, such as "repository_dispatch is not permitted for this session type.", is a different error. It says nothing about repository access; see [What Claude can do with GitHub Actions](#what-claude-can-do-with-github-actions).
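
The checks in this section can be sketched as one triage function. `diagnose` and its parameters are hypothetical, and it spots a GitHub Actions refusal by the `repository_dispatch` message quoted above.

```python
from typing import Optional


def diagnose(message: str, org_status: str, level: Optional[str], is_write: bool) -> str:
    """Hypothetical triage helper.

    level is the repository's level in the channel's Claude's access table,
    or None if the repository isn't listed there. is_write is True for a
    push, pull request, or comment.
    """
    # This message is a GitHub Actions refusal, not an access problem.
    if "repository_dispatch is not permitted for this session type" in message:
        return "GitHub Actions restriction"
    # The remaining checks follow the table's order.
    if org_status != "Connected":
        return "Fix the organization link"
    if level is None:
        return "Grant the repository to this channel"
    if is_write and level == "Read-only":
        return "Set the repository to Read and write"
    return "Start a fresh thread and name the repository"


print(diagnose("403", "Connected", "Read-only", is_write=True))
```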

## How granted repositories reach a session

Granting a repository, whether picked for a place or held in a bundle, makes it *available* to Claude in any channel where that grant applies. The grant doesn't clone the code into a session. A session starts with no repositories checked out; Claude clones one when the request names it, or when someone in the thread tells it which repository to add. Tell your team to name the repository in the first message of a code task.

### What loads from a repository

When Claude clones a granted repository into a session, the repository's Claude Code configuration loads on the next turn after the clone completes, so project context arrives without further prompting:

* `CLAUDE.md`, `.claude/CLAUDE.md`, and `.claude/rules/*.md` load as project context
* Skills in `.claude/skills/` load, so Claude can use them in the session

[Hooks](https://code.claude.com/docs/en/hooks) in a repository's `.claude/settings.json` don't run in the session. A repository's `.mcp.json` is never loaded.

Repository skills apply only in sessions that have the repository. To give a skill to every channel under a scope, add it through a [skills repository](/docs/claude-tag/admins/skills-repo).
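
To audit a repository against these rules, you could classify its file paths as in this sketch. `classify` is a hypothetical helper, and it assumes paths are relative to the repository root.

```python
from pathlib import PurePosixPath


def classify(path: str) -> str:
    """Hypothetical helper: how a repository file is treated in a session."""
    p = PurePosixPath(path)
    if path in ("CLAUDE.md", ".claude/CLAUDE.md"):
        return "project context"
    # The .claude/rules/*.md pattern.
    if p.parent == PurePosixPath(".claude/rules") and p.suffix == ".md":
        return "project context"
    if p.parts[:2] == (".claude", "skills"):
        return "skill"
    if path == ".claude/settings.json":
        return "hooks don't run"
    if path == ".mcp.json":
        return "never loaded"
    return "not covered by these rules"


# Sample paths; the rule and skill names are hypothetical.
for path in ["CLAUDE.md", ".claude/rules/style.md", ".claude/skills/deploy/SKILL.md", ".mcp.json"]:
    print(f"{path}: {classify(path)}")
```

The output of `git ls-files` has the relative, slash-separated form this function expects.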

### Install project dependencies

Every session runs in an isolated sandbox with a standard set of preinstalled tools. There are two places to add what a project needs beyond that set, such as a specific language runtime or a database client:

* **For every session in a channel**, an admin adds the install commands to the setup script of the environment the channel's sessions run on. See [Configure the environment for a scope](/docs/claude-tag/admins/customize#configure-the-environment-for-a-scope).
* **For one repository**, add the install commands to the repository's `CLAUDE.md`.

Claude treats `CLAUDE.md` as guidance to follow when a task calls for it, not as an unconditional setup step. Write each install as a precondition of the work it supports, for example "install the SDK before building or running tests", so Claude runs it when a task touches that code. The sandbox is fresh for every session, so the installs repeat each time Claude works in the repository.

Prefer the standard package manager and its default registry over a vendor install script or a third-party package source. Package managers such as `apt`, `pip`, `npm`, and `dotnet` reach their default registries from the sandbox; downloads from other hosts can be blocked at the sandbox's [egress boundary](/docs/claude-tag/concepts/security-and-data#network-egress). An Owner or a [Claude Tag admin](/docs/claude-tag/admins/restrict-access#delegate-claude-tag-administration) can allow an additional host with a domain entry on a bundle; see [Allow a host without a credential](/docs/claude-tag/admins/add-connections#allow-a-host-without-a-credential).
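
To find hosts that might need a domain entry, you could scan your install instructions for URLs. In this sketch, `hosts_to_review`, the sample text, and `downloads.example.com` are hypothetical, and the list of default registry hosts is an assumption, not the sandbox's actual allowlist.

```python
import re
from urllib.parse import urlparse

# Assumption: common default registry hosts for pip, npm, and dotnet.
# This is not the sandbox's actual allowlist.
DEFAULT_REGISTRY_HOSTS = {
    "pypi.org",
    "files.pythonhosted.org",
    "registry.npmjs.org",
    "api.nuget.org",
}


def hosts_to_review(text: str) -> list:
    """Return hosts named in URLs that aren't in the assumed default set."""
    urls = re.findall(r"https?://[^\s\"'`),>]+", text)
    # rstrip drops a sentence-ending period that follows a bare host.
    hosts = {(urlparse(url).hostname or "").rstrip(".") for url in urls}
    return sorted(h for h in hosts if h and h not in DEFAULT_REGISTRY_HOSTS)


# Hypothetical CLAUDE.md lines, each written as a precondition of the work.
SAMPLE = """\
Run pip install -r requirements.txt before running tests.
Download https://downloads.example.com/sdk.tar.gz before building.
"""
print(hosts_to_review(SAMPLE))  # ['downloads.example.com']
```

The scan only sees URLs written in the text, so it misses redirects and hosts that an install script contacts on its own.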

## What Claude can do with GitHub Actions

In a channel, Claude acts on GitHub as the Claude GitHub App, and that identity carries a fixed set of GitHub Actions permissions. In a repository granted [**Read-only**](#grant-a-repository-read-only), Claude can read workflow runs but not change them. Adding `api.github.com` as a [custom connector](/docs/claude-tag/admins/connections/custom) with your own token doesn't change these permissions; Claude's GitHub requests always act as the Claude GitHub App.

In a repository granted **Read and write**, Claude can:

* Read workflow runs, jobs, logs, and artifacts, so it follows a pull request's CI and reports the result
* Re-run a workflow run or its failed jobs, cancel a run in progress, and dispatch a `workflow_dispatch` workflow
* Delete runs, logs, or artifacts, and enable or disable a workflow
* Trigger `push` and `pull_request` workflows by pushing a branch or opening a pull request, the same way any other author does
* Edit files under `.github/workflows/` and open a pull request with the change, like any other file

Claude can't:

* Send a `repository_dispatch` event
* Approve a workflow run that's waiting on approval, or its pending deployments

A request for either is refused with a `403`; a `repository_dispatch` request returns "repository_dispatch is not permitted for this session type." Approving a held run or a pending deployment releases a checkpoint GitHub inserted for a person, so do it from the repository's **Actions** tab on github.com.
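
A minimal sketch of these rules in a channel. The operation labels and `is_allowed` are hypothetical names (apart from `workflow_dispatch` and `repository_dispatch`), and treating every change as needing **Read and write** follows the description above.

```python
# Hypothetical labels for the operations described in this section.
READ_OPERATIONS = {"read_runs"}
WRITE_OPERATIONS = {
    "rerun", "cancel", "workflow_dispatch", "delete",
    "enable_or_disable_workflow", "edit_workflow_file",
}
REFUSED_OPERATIONS = {"repository_dispatch", "approve_run", "approve_deployment"}


def is_allowed(operation: str, level: str) -> bool:
    """Hypothetical check; level is "Read-only" or "Read and write"."""
    if operation in REFUSED_OPERATIONS:
        return False  # refused with a 403 at any level
    if operation in WRITE_OPERATIONS:
        return level == "Read and write"
    if operation in READ_OPERATIONS:
        return True
    raise ValueError(f"unknown operation: {operation}")


print(is_allowed("workflow_dispatch", "Read and write"))    # True
print(is_allowed("repository_dispatch", "Read and write"))  # False
```

Note the two similar names: if you want Claude to start a workflow on request, give that workflow a `workflow_dispatch` trigger rather than `repository_dispatch`.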

## Require a second approval on Claude's pull requests

Claude is the author of the pull requests it opens, from a channel or a DM, so GitHub's rule against approving your own pull request applies to Claude and not to the person who asked for the change. On a branch that requires one approving review, the person who asked Claude for a change can approve and merge it alone. If you want a second person to look at Claude's work before it merges, require the second review in GitHub.

GitHub gives you two ways, both set in a branch protection rule or ruleset on each branch Claude opens pull requests against.

* **Require two approving reviews.** GitHub's built-in setting. It applies to pull requests from people too.
* **Require a status check that only Claude's pull requests must pass.** A check you build and maintain, for example a GitHub Actions workflow that fails on pull requests authored by `claude[bot]` (or by your own app's `<slug>[bot]` login on [GitHub Enterprise Server](#github-enterprise-server)) until two people have approved, and passes on pull requests people open.

With either, also turn on dismissing stale approvals when new commits are pushed, so an approval doesn't carry over to a later push. See [About protected branches](https://docs.github.com/en/repositories/configuring-branches-and-merges-in-your-repository/managing-protected-branches/about-protected-branches) and [About status checks](https://docs.github.com/en/pull-requests/reference/status-checks) in GitHub's documentation.
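
The pass/fail logic for the status check option might look like this sketch. It assumes `reviews` is the chronological list returned by GitHub's REST endpoint for listing a pull request's reviews, with `state`, `user.login`, and `user.type` on each item. `check_passes` and the sample logins are hypothetical, and fetching the reviews is left to your workflow.

```python
def check_passes(author, reviews, bot_logins=frozenset({"claude[bot]"}), required=2):
    """Hypothetical check: bot-authored pull requests need `required` human approvals."""
    if author not in bot_logins:
        return True  # pull requests people open always pass

    latest = {}
    for review in reviews:  # assumption: oldest review first
        user = review.get("user") or {}
        if user.get("type") != "User":
            continue  # skip bots and reviews with no user
        # Comment-only reviews don't replace a person's earlier verdict.
        if review["state"] in ("APPROVED", "CHANGES_REQUESTED", "DISMISSED"):
            latest[user["login"]] = review["state"]

    approvals = sum(state == "APPROVED" for state in latest.values())
    return approvals >= required


def review(login, state):
    """Build a sample review in the assumed shape."""
    return {"user": {"login": login, "type": "User"}, "state": state}


one = [review("alice", "APPROVED")]
two = one + [review("bob", "APPROVED")]
print(check_passes("claude[bot]", one))  # False
print(check_passes("claude[bot]", two))  # True
```

Keeping one verdict per login stops a person from counting twice. A real workflow would also need to re-run on `pull_request_review` events, and should count only reviewers with write access, which this sketch doesn't check.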

## Scheduled work uses the same connection

Scheduled jobs use the same GitHub connection as interactive work, with nothing extra to configure. A recurring job that can't reach its repository skips that run and retries on its next schedule; after three consecutive failed runs spanning at least an hour, it disables itself. A one-time job that can't reach its repository is disabled on the first failure; the routine's page shows why.
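
A minimal sketch of the disable rule, assuming it means at least three consecutive failures with at least an hour between the first and the latest. `should_disable` and the sample schedule are hypothetical.

```python
from datetime import datetime, timedelta


def should_disable(recurring: bool, failure_streak: list) -> bool:
    """Hypothetical rule; failure_streak holds consecutive failure times, oldest first."""
    if not failure_streak:
        return False
    if not recurring:
        return True  # a one-time job is disabled on its first failure
    # Assumption: both the count and the span must be met.
    span = failure_streak[-1] - failure_streak[0]
    return len(failure_streak) >= 3 and span >= timedelta(hours=1)


# Hypothetical job that runs every 15 minutes and keeps failing.
start = datetime(2025, 1, 1, 9, 0)
failures = [start + timedelta(minutes=15 * i) for i in range(5)]
print(should_disable(True, failures[:3]))  # False (30-minute span)
print(should_disable(True, failures))      # True (60-minute span)
```

Under this reading, a job that runs every 15 minutes is disabled on its fifth consecutive failure, while an hourly job is disabled on its third.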

## GitHub Enterprise

### GitHub Enterprise Cloud with data residency

Register organizations on `*.ghe.com` (Enterprise Cloud with data residency) the same way as a GitHub Enterprise Server host, as described in the next section.

### GitHub Enterprise Server

GitHub Enterprise Server (GHES) instances are supported when they're reachable from the public internet. A GHES host on a private network without a public address can't be connected.

On GHES, you create the GitHub App on your own instance instead of installing Anthropic's. The setup is shared with Claude Code; follow the [Claude Code GitHub Enterprise Server guide](https://code.claude.com/docs/en/github-enterprise-server) to create and register the app. After you register the GHE host, the dialog for adding a repository to a bundle shows a **GitHub instance** picker; select your host there to grant its repositories.

Registering a GHE host with your Claude organization isn't fully self-serve. If the guide doesn't get you through the whole setup, contact your account team.

#### GitHub Enterprise Server in direct messages

In a [one-to-one direct message](/docs/claude-tag/concepts/agent-identity#direct-message-channels), Claude reaches repositories on a registered host through the sender's own GitHub Enterprise account instead of the bundle's grants. Claude adds a repository to a DM session only when both of these are true:

* The sender's GitHub Enterprise account has push access to the repository
* Your GitHub App's installation on the instance includes the repository

If the sender hasn't connected their GitHub Enterprise account on claude.ai yet, Claude replies with a link to connect it. After connecting, the sender asks Claude to add the repository again.

In channels, Claude uses the repositories granted through bundles, as it does for github.com. A person's own GitHub Enterprise connection doesn't apply in channels.
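
The difference between DMs and channels on a registered host can be sketched as follows. `reach_repository`, its parameters, and its return values are hypothetical names used only to restate the rules in this section.

```python
def reach_repository(
    in_dm: bool,
    granted_by_bundle: bool = False,
    sender_connected: bool = False,
    sender_can_push: bool = False,
    app_includes_repo: bool = False,
) -> str:
    """Hypothetical helper for a repository on a registered GHES host."""
    if not in_dm:
        # Channels use bundle grants; a person's own connection doesn't apply.
        return "added" if granted_by_bundle else "not added"
    if not sender_connected:
        return "reply with a link to connect"
    # DMs ignore bundle grants and need both conditions.
    return "added" if sender_can_push and app_includes_repo else "not added"


print(reach_repository(in_dm=True, granted_by_bundle=True))
print(reach_repository(in_dm=False, granted_by_bundle=True))
```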

## Related resources

* [Configure per-channel access](/docs/claude-tag/admins/attach-to-scope): add the bundle to the workspaces and channels that need it
* [Set up routines](/docs/claude-tag/users/proactivity): the scheduled jobs that use this connection