# Configure GitLab access
Source: https://claude.com/docs/claude-tag/admins/configure-gitlab

Give Claude its own GitLab identity to read projects, manage issues, review merge requests, and check pipelines. Covers the account, token, and connector.

Connecting GitLab lets Claude use the GitLab API to read repository contents, manage issues, review and comment on merge requests, and check pipeline status from any channel where the GitLab connector applies. Unlike the GitHub setup, there is no Claude app to install in GitLab. Instead, you give Claude its own GitLab user and add that user's personal access token as a connector.

The connector is API-only. The token authenticates GitLab API requests, not git operations, so cloning a private project or pushing to any project over HTTPS fails even with the connector in place. To clone a repository into the session workspace, connect it through [GitHub](/docs/claude-tag/admins/configure-github) instead.
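
To illustrate what reading a repository without cloning looks like, here is a minimal sketch that builds the GitLab REST API URL for one file's raw contents. The `raw_file_url` helper, the `acme/web` project, the file path, and the `main` branch are hypothetical, and the exact calls Claude makes may differ.

```python
from urllib.parse import quote, urlencode


def raw_file_url(host: str, project: str, path: str, ref: str) -> str:
    """Hypothetical helper: API URL for one file's raw contents at a given ref."""
    # Slashes in the project path and file path must be percent-encoded,
    # because each one occupies a single URL segment.
    project_id = quote(project, safe="")
    file_path = quote(path, safe="")
    query = urlencode({"ref": ref})
    return (
        f"https://{host}/api/v4/projects/{project_id}"
        f"/repository/files/{file_path}/raw?{query}"
    )


# Hypothetical project, file, and branch.
print(raw_file_url("gitlab.com", "acme/web", "src/app.py", "main"))
# https://gitlab.com/api/v4/projects/acme%2Fweb/repository/files/src%2Fapp.py/raw?ref=main
```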

A dedicated service account keeps Claude's GitLab activity attributed to a single identity you control. You decide which groups and projects it can reach by granting that account membership the same way you would for a person, and you can revoke or rescope it at any time without touching anyone else's access.

## Prerequisites

* The **Owner** role or the [**Claude Tag Admin** permission](/docs/claude-tag/admins/restrict-access#delegate-claude-tag-administration) in your Claude organization, to add a connector.
* Permission in GitLab to create a user (or a [service account](https://docs.gitlab.com/user/profile/service_accounts/) on tiers that offer it) and to add that user to the groups or projects Claude should reach.

## Create a dedicated GitLab account for Claude

Create a GitLab user that exists only for Claude, for example `claude@yourcompany.example.com`. On GitLab Premium or Ultimate, a [service account](https://docs.gitlab.com/user/profile/service_accounts/) is the cleanest fit because it is clearly non-human. On other tiers, a regular user works the same way; treat it as a bot seat.

Set the account's display name and avatar to whatever you want teammates to see on Claude's comments and issue activity.
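
If you prefer to script this step, the sketch below builds a request to create a group service account. It assumes GitLab's `POST /groups/:id/service_accounts` endpoint is available on your tier; check it against your GitLab version. The helper name, group ID, names, and owner token are hypothetical placeholders.

```python
import json
from urllib.request import Request


def create_service_account_request(
    host: str, group_id: int, owner_token: str, name: str, username: str
) -> Request:
    """Hypothetical helper: build (but do not send) the create-account request."""
    # Assumption: this endpoint and these fields are available on your tier.
    body = json.dumps({"name": name, "username": username}).encode()
    return Request(
        f"https://{host}/api/v4/groups/{group_id}/service_accounts",
        data=body,
        # This is your own token as group owner, not Claude's token.
        headers={"PRIVATE-TOKEN": owner_token, "Content-Type": "application/json"},
        method="POST",
    )


# Hypothetical group ID, token, and names.
request = create_service_account_request(
    "gitlab.com", 1234, "glpat-placeholder", "Claude", "acme-claude-bot"
)
print(request.get_method(), request.full_url)
# POST https://gitlab.com/api/v4/groups/1234/service_accounts
```

Pass the request to `urllib.request.urlopen` to send it, and keep the user ID from the response for granting membership.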

## Grant the account access to your groups and projects

Add the service account as a member of each GitLab group or project Claude should work in. Granting at the group level is usually simpler than adding it to projects one at a time, and it means new projects in that group are reachable without another grant.

The role you grant determines which API calls succeed. Grant the lowest role that covers what you want Claude to do: reading code and browsing issues and merge requests needs less than creating issues, posting review comments, or acting on pipelines. See GitLab's [permissions reference](https://docs.gitlab.com/user/permissions/) for what each role allows.
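
As a minimal sketch of a group-level grant, this builds a request to GitLab's group members API, which expresses roles as numeric access levels. The helper name, IDs, token, and the choice of Reporter are hypothetical; pick the role from the permissions reference.

```python
import json
from urllib.request import Request

# A subset of GitLab's roles and their numeric access levels.
ACCESS_LEVELS = {"guest": 10, "reporter": 20, "developer": 30, "maintainer": 40}


def add_group_member_request(
    host: str, group_id: int, user_id: int, role: str, owner_token: str
) -> Request:
    """Hypothetical helper: build (but do not send) the add-member request."""
    body = json.dumps(
        {"user_id": user_id, "access_level": ACCESS_LEVELS[role]}
    ).encode()
    return Request(
        f"https://{host}/api/v4/groups/{group_id}/members",
        data=body,
        headers={"PRIVATE-TOKEN": owner_token, "Content-Type": "application/json"},
        method="POST",
    )


# Hypothetical group ID, Claude user ID, role, and token.
request = add_group_member_request(
    "gitlab.com", 1234, 5678, "reporter", "glpat-placeholder"
)
print(request.data.decode())
# {"user_id": 5678, "access_level": 20}
```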

## Generate a personal access token

Create a [personal access token](https://docs.gitlab.com/user/profile/personal_access_tokens/) for the account. For a GitLab.com service account, create the token from the group's service account settings or through the API; for a regular bot user, sign in as it and create the token from its profile. The token starts with `glpat-`.

| Scope | When to grant it |
| :- | :- |
| `api` | Read and write. Required for Claude to create and update issues, post comments, and act on pipelines. |
| `read_api` | Read-only. Use this instead of `api` if you want Claude to browse and answer questions but never write. |

Set an expiry that matches your rotation policy, and copy the token to secure storage right away; GitLab shows it only once, at creation.
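
For the API route, this sketch builds a token-creation request with one scope and an expiry derived from a rotation period. It assumes GitLab's `POST /groups/:id/service_accounts/:user_id/personal_access_tokens` endpoint; confirm it for your GitLab version. The helper, IDs, token name, and 90-day period are hypothetical.

```python
import json
from datetime import date, timedelta
from urllib.request import Request


def create_token_request(
    host: str,
    group_id: int,
    user_id: int,
    owner_token: str,
    allow_writes: bool,
    rotation_days: int,
    today: date,
) -> Request:
    """Hypothetical helper: build (but do not send) the create-token request."""
    payload = {
        "name": "claude-connector",  # hypothetical token name
        # `api` for read and write, `read_api` for read-only.
        "scopes": ["api" if allow_writes else "read_api"],
        "expires_at": (today + timedelta(days=rotation_days)).isoformat(),
    }
    # Assumption: this endpoint is available on your tier and version.
    url = (
        f"https://{host}/api/v4/groups/{group_id}"
        f"/service_accounts/{user_id}/personal_access_tokens"
    )
    return Request(
        url,
        data=json.dumps(payload).encode(),
        headers={"PRIVATE-TOKEN": owner_token, "Content-Type": "application/json"},
        method="POST",
    )


# Hypothetical read-only token with a 90-day rotation period.
request = create_token_request(
    "gitlab.com", 1234, 5678, "glpat-placeholder", False, 90, date(2025, 1, 1)
)
print(json.loads(request.data)["expires_at"])
# 2025-04-01
```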

> [!NOTE]
>
> Group access tokens and project access tokens also work in the connector's token field. A service account is recommended because one token covers every group you add the account to, and you choose the name that appears on comments and issues. A group or project token is scoped to a single group or project and appears under a GitLab-generated bot name.
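
Before pasting a token into Claude, you can check which identity it acts as and which scopes it carries. This is a minimal sketch, assuming GitLab's `GET /user` and `GET /personal_access_tokens/self` endpoints; the helper names and sample values are hypothetical.

```python
import json
from urllib.request import Request, urlopen


def api_get(host: str, path: str, token: str) -> dict:
    """Hypothetical helper: send an authenticated GET and decode the JSON body."""
    request = Request(
        f"https://{host}/api/v4{path}", headers={"PRIVATE-TOKEN": token}
    )
    with urlopen(request, timeout=10) as response:
        return json.load(response)


def summarize(user: dict, token_info: dict) -> str:
    """Combine the identity and token details into one line."""
    scopes = ", ".join(token_info["scopes"])
    return f"{user['username']} | {scopes} | expires {token_info['expires_at']}"


def describe_token(host: str, token: str) -> str:
    """Fetch both records; makes two network calls."""
    user = api_get(host, "/user", token)
    token_info = api_get(host, "/personal_access_tokens/self", token)
    return summarize(user, token_info)


# Hypothetical sample values, so this runs without network access.
print(
    summarize(
        {"username": "acme-claude-bot"},
        {"scopes": ["read_api"], "expires_at": "2025-04-01"},
    )
)
# acme-claude-bot | read_api | expires 2025-04-01
```

Call `describe_token("gitlab.com", token)` with the real token. If the username is your own, you copied a token from the wrong account.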

## Add the token as a connector

The first GitLab token you add from the **Claude's connectors** tab is turned on in every workspace and channel as soon as you save it. To add GitLab only for the channels a bundle covers, add it from the bundle's page under **What's in it** instead; see [Create a bundle](/docs/claude-tag/admins/add-connections#create-a-bundle). To add it for one workspace or channel, [connect it from that place's page](/docs/claude-tag/admins/add-connections#connect-a-service-for-one-workspace-or-channel).

**1. Open Claude's connectors**

Go to [**Organization settings > Claude Tag**](https://claude.ai/admin-settings/claude-tag). Under **Claude's access**, select the **Claude's connectors** tab and click **Add**.

**2. Connect GitLab**

Search for **GitLab** and select it. Paste the token into **Claude's personal access token** and click **Connect**.

**3. Choose where GitLab applies**

If this is the first GitLab token you've added, GitLab is now on in every workspace and channel. Any later token stays turned off everywhere until you choose where it applies under **Assign access** on GitLab's page. To use GitLab in only some channels, [restrict it on GitLab's page](/docs/claude-tag/admins/add-connections#restrict-a-connector-to-some-channels).

**4. Add the GitLab plugin**

If your organization's plugin library includes a GitLab plugin, add it where GitLab applies so Claude knows how to call the GitLab API. See [Attach plugins](/docs/claude-tag/admins/add-connections#attach-plugins). The plugin is optional: the connector works without it, and the plugin adds ready-made workflows.

[Agent Proxy](/docs/claude-tag/concepts/agent-identity#agent-proxy) injects the token on every API request to your GitLab host, at the network boundary outside the sandbox.

## Self-managed GitLab

Self-managed GitLab instances are supported when reachable from the public internet. In the **Connect GitLab** form, open the **Advanced** tab and add your instance's hostname under **Allowed websites**; `gitlab.com` is preset for GitLab SaaS. In an Anthropic-hosted environment, an instance on a private network without a public address can't be connected.
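
As a rough pre-check, this sketch tests whether a hostname resolves to at least one public address. The helper names and sample addresses are hypothetical, and a public address alone doesn't prove reachability, since a firewall can still block inbound traffic.

```python
import ipaddress
import socket


def resolve(hostname: str) -> list[str]:
    """Hypothetical helper: return the IP addresses DNS gives for HTTPS."""
    infos = socket.getaddrinfo(hostname, 443, proto=socket.IPPROTO_TCP)
    # Drop any IPv6 zone suffix such as "%eth0" before parsing.
    return sorted({info[4][0].split("%")[0] for info in infos})


def has_public_address(addresses: list[str]) -> bool:
    """True if any address is globally routable rather than private or reserved."""
    return any(ipaddress.ip_address(addr).is_global for addr in addresses)


# Hypothetical sample addresses, so this runs without a DNS lookup.
print(has_public_address(["10.0.0.5"]))             # False
print(has_public_address(["10.0.0.5", "8.8.8.8"]))  # True
```

Run `has_public_address(resolve(hostname))` from outside your corporate network, because internal DNS may return different addresses than public DNS.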

## Verify GitLab access

* GitLab appears on the **Claude's connectors** tab. On GitLab's page, the **Access from** table lists the token, and **Used at** shows where it applies.
* In a channel where GitLab applies, `@Claude what can you access from this channel?` returns GitLab.
* In that same channel, ask Claude to list the open issues in one of your GitLab projects. Claude returns them without prompting for credentials.
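
If the last check fails, you can run a similar query directly with Claude's token to tell a GitLab permission problem from a connector problem. This is a minimal sketch using GitLab's project issues API; the helper names, the `acme/web` project, and the sample issue are hypothetical.

```python
import json
from urllib.parse import quote, urlencode
from urllib.request import Request, urlopen


def open_issues_url(host: str, project: str) -> str:
    """Hypothetical helper: URL for the first page of a project's open issues."""
    query = urlencode({"state": "opened", "per_page": 100})
    return f"https://{host}/api/v4/projects/{quote(project, safe='')}/issues?{query}"


def format_issues(issues: list[dict]) -> list[str]:
    """Render each issue as '#<project-level ID> <title>'."""
    return [f"#{issue['iid']} {issue['title']}" for issue in issues]


def list_open_issues(host: str, project: str, token: str) -> list[str]:
    """Fetch up to 100 open issues; makes one network call."""
    request = Request(open_issues_url(host, project), headers={"PRIVATE-TOKEN": token})
    with urlopen(request, timeout=10) as response:
        return format_issues(json.load(response))


# Hypothetical project and sample issue, so this runs without network access.
print(open_issues_url("gitlab.com", "acme/web"))
print(format_issues([{"iid": 7, "title": "Fix login redirect"}]))
# ['#7 Fix login redirect']
```

If this call succeeds but Claude can't list the issues, check where the connector applies. If it fails, check the token and the account's membership in that project.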

## Related resources

* [Connect GitLab](/docs/claude-tag/admins/connections/gitlab): the credential field reference and how GitLab differs from GitHub
* [Give Claude access](/docs/claude-tag/admins/add-connections): the full connector and bundle reference
* [Configure GitHub access](/docs/claude-tag/admins/configure-github): the separate setup for GitHub, which uses a GitHub App