# Customize Claude Tag
Source: https://claude.com/docs/claude-tag/admins/customize

Claude Tag is customized per scope (a channel, a workspace, or your whole organization), not per user. This page covers what admins set in claude.ai, what anyone can change from the channel, and what stays fixed.

Claude Tag's behavior is shaped by four layers, each set in a different place:

| Layer | What it is | Who sets it | Where |
| :- | :- | :- | :- |
| **Connectors** | The systems Claude can reach and the credentials it uses for each (GitHub, Drive, Datadog, your APIs) | Owner or [Claude Tag admin](/docs/claude-tag/admins/restrict-access#delegate-claude-tag-administration); a [channel manager](/docs/claude-tag/admins/restrict-access#delegate-channel-setup-to-channel-managers) for their assigned channels | The **Claude's connectors** tab and [bundles](/docs/claude-tag/admins/add-connections) under **Claude's access**, or the channel's Configure page for a channel manager |
| **Plugins and skills** | Instructions that teach Claude how to use a tool or follow a process. A plugin bundles one or more [skills](https://code.claude.com/docs/en/skills). | Owner or [Claude Tag admin](/docs/claude-tag/admins/restrict-access#delegate-claude-tag-administration); channel members can add plugins to their channel unless an admin restricts editing | The **Skills and plugins** tab under **Claude's access**, a [bundle](/docs/claude-tag/admins/add-connections#attach-plugins), a [skills repository](/docs/claude-tag/admins/skills-repo), or the channel's Configure page |
| **Custom instructions** | Standing guidance read in every session at a scope (team conventions, output formats). Outranks channel memory. | Owner for any scope; [Claude Tag admin](/docs/claude-tag/admins/restrict-access#delegate-claude-tag-administration) for workspace and channel scopes; channel members for the channel scope, from the [Configure page](/docs/claude-tag/users/good-habits#configure-claude-for-a-channel) | [Per-scope instructions](/docs/claude-tag/admins/attach-to-scope#add-custom-instructions) |
| **Channel memory** | Facts Claude saves while working in a channel | Anyone in the channel | By [telling Claude](/docs/claude-tag/users/memory) |

Connectors and plugins decide what Claude *can do*; instructions and memory shape *how it does it*.
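
To picture how the last two layers interact, here is a minimal sketch of custom instructions outranking channel memory. It assumes guidance can be reduced to topic and value pairs, which is a simplification, because real instructions and memory are free text. The function name, topics, and values are hypothetical.

```python
def effective_guidance(instructions: dict[str, str], memory: dict[str, str]) -> dict[str, str]:
    """Hypothetical model: merge both layers, letting instructions win a conflict."""
    # In a dict literal, later keys overwrite earlier ones, so instructions go last.
    return {**memory, **instructions}


# Assumption: each piece of guidance is a single topic mapped to a single value.
memory = {"report_format": "table", "long_posts": "ask first"}
instructions = {"report_format": "bullets"}

print(effective_guidance(instructions, memory))
# {'report_format': 'bullets', 'long_posts': 'ask first'}
```

In this model, memory still applies to any topic the instructions leave open.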

## Settings admins control

Access and organization-wide behavior are set at [`claude.ai/admin-settings/claude-tag`](https://claude.ai/admin-settings/claude-tag), per scope (a scope is a channel, a workspace, or your whole organization), so the same agent can work differently in different channels. Each scope has its own page on the **Channels** tab under **Claude's access**, and the **Slack** page there covers your whole organization.

Most controls below need the Owner role or, on the Enterprise plan, the [**Claude Tag Admin** permission](/docs/claude-tag/admins/restrict-access#delegate-claude-tag-administration); the [permissions table](/docs/claude-tag/admins/restrict-access#permissions-by-role) lists each action and who can take it.

| Setting | What it does | More |
| :- | :- | :- |
| Custom instructions | Standing guidance, such as team conventions, that Claude reads in every session in a scope. Outranks channel memory. | [Add custom instructions](/docs/claude-tag/admins/attach-to-scope#add-custom-instructions) |
| How Claude participates | When Claude replies to a channel's messages. This setting exists only on channels. Channel members can change it too, from Slack or the channel's Configure page, unless the scope's [**Channel member edits**](/docs/claude-tag/admins/attach-to-scope#restrict-who-can-set-channel-instructions) setting is **Block**. | [Turn automatic replies on or off](/docs/claude-tag/users/when-claude-responds#turn-automatic-replies-on-or-off) |
| Plugins | Collections of one or more skills that teach Claude how to use a tool or follow a process | [Attach plugins](/docs/claude-tag/admins/add-connections#attach-plugins) |
| Connectors | Which systems Claude can reach from each channel | [Add a connector](/docs/claude-tag/admins/add-connections) |
| Model | Which Claude model handles sessions in a scope | [Choose the model for a scope](#choose-the-model-for-a-scope) |
| Auto mode allow rules | Actions pre-approved in a scope's sessions that Claude's permission checker would otherwise flag or stop | [Auto mode allow rules](#auto-mode-allow-rules) |
| Environment | Which cloud environment a scope's sessions run in | [Configure the environment for a scope](#configure-the-environment-for-a-scope) |
| Enable Claude Tag | Turns Claude on or off in a scope. On the **Slack** page, the switch is labeled **Respond in all channels** or **Respond in channels**. | [Turn Claude Tag on or off and set the version for a scope](/docs/claude-tag/admins/workspaces#turn-claude-tag-on-or-off-and-set-the-version-for-a-scope) |
| Claude Tag version | Sets the version for a scope: **New**, or **Inherit** on a workspace or channel. **Legacy (disabled)** can't be selected. Where a scope is still set to it, a channel mention gets [a notice or no reply](/docs/claude-tag/admins/restrict-access#migrate-from-the-earlier-claude-in-slack) instead of an answer. | [Turn Claude Tag on or off and set the version for a scope](/docs/claude-tag/admins/workspaces#turn-claude-tag-on-or-off-and-set-the-version-for-a-scope) |

### Claude Tag connectors are separate from personal connectors

An Owner or a [Claude Tag admin](/docs/claude-tag/admins/restrict-access#delegate-claude-tag-administration) configures Claude Tag connectors, plugins, and skills, and they apply per scope. They are separate from the personal connectors, skills, or MCP servers an individual user has set up in their own claude.ai or Claude Desktop account. A user's personal connectors are not part of a channel's configuration, and the channel's connectors are not listed among that user's personal connectors in claude.ai.

Claude can [use a user's personal connectors in a channel](/docs/claude-tag/concepts/personal-connectors) for that user's own tasks, after the user allows it. That work runs with the user's permissions and is recorded under their name.

Projects in claude.ai are separate too. Claude doesn't read a Project's instructions or knowledge in Slack, and a channel can't be pointed at a Project. Put standing guidance for a channel in its [custom instructions](/docs/claude-tag/admins/attach-to-scope#add-custom-instructions).

To give Claude access to a tool that isn't in the **Add a connector** list, including a custom MCP server, see [Connect a service that isn't in the list](/docs/claude-tag/admins/connections/custom).

## Change behavior from the channel

Everything in the table below is open to channel members, with no admin involved.

| To change | Say something like | More |
| :- | :- | :- |
| How Claude formats output | "remember for this channel: post reports as a table" | [Memory](/docs/claude-tag/users/memory) |
| How chatty Claude is | "ask before posting anything longer than a screen" | [Memory](/docs/claude-tag/users/memory) |
| When Claude follows a thread | "stay quiet in this thread unless someone tags you" | [Control when Claude Tag responds](/docs/claude-tag/users/when-claude-responds) |
| What Claude does on a schedule | "every morning at 9, post a digest of open threads" | [Set up routines](/docs/claude-tag/users/proactivity) |
| What Claude remembers | "what do you remember about this channel?" then correct it | [Memory](/docs/claude-tag/users/memory) |

Changes in the table above are saved to channel memory. To confirm one was saved, ask Claude what it remembers about the channel.

Members can also tailor how Claude works in the channel from its Configure page on claude.ai. The **Configure** link in the footer of any Claude reply in the channel opens it, and if a member sends [`@Claude !configure`](/docs/claude-tag/users/commands#get-the-link-to-configure-a-channel) in the channel, Claude replies with a link to it. Anyone in the channel who is also a member of your Claude organization can edit settings for that channel there, unless an admin has [restricted editing to admins](/docs/claude-tag/admins/attach-to-scope#restrict-who-can-set-channel-instructions). The **Channel instructions** field on that page holds standing guidance that outranks memory. See [configure Claude for a channel](/docs/claude-tag/users/good-habits#configure-claude-for-a-channel).

The Configure page also shows the channel's resolved access. Its **Tools and access** tab lists the channel's connections and any allowed domains, which members can see but not change there.

The same tab's **Plugins** card lists the plugins available to Claude in the channel; members can add plugins there unless an admin has [restricted editing to admins](/docs/claude-tag/admins/attach-to-scope#restrict-who-can-set-channel-instructions). The card groups plugins **Added by your admin**, which members can't remove, separately from plugins **Added by members**, which members can remove.

The **Scheduled tasks** tab lists the channel's [routines](/docs/claude-tag/users/proactivity) with each one's schedule, status, and last run.
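
The editing rules for ordinary members can be sketched as one check. The action names and the function are hypothetical, and the set covers only editing channel instructions and adding plugins.

```python
# Hypothetical action names for edits a member can make on the Configure page.
MEMBER_EDITABLE = {"edit_instructions", "add_plugin"}


def member_can_edit(action: str, in_channel: bool, in_org: bool, restricted: bool) -> bool:
    """Return True if an ordinary member may make this edit (illustrative only)."""
    # A member must be in the channel and in the Claude organization.
    if not (in_channel and in_org):
        return False
    # Restricting editing to admins blocks both edits listed here.
    if restricted:
        return False
    # Connections, allowed domains, and admin-added plugins are left out of the set.
    return action in MEMBER_EDITABLE


print(member_can_edit("add_plugin", True, True, restricted=False))           # True
print(member_can_edit("remove_admin_plugin", True, True, restricted=False))  # False
print(member_can_edit("add_plugin", True, True, restricted=True))            # False
```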

On the Enterprise plan, an Owner can name [channel managers](/docs/claude-tag/admins/restrict-access#delegate-channel-setup-to-channel-managers) for a channel, and so can a [Claude Tag admin](/docs/claude-tag/admins/restrict-access#delegate-claude-tag-administration) whose role also sets **Identity & Access** to **Can manage**. Channel managers set the channel's default model, repositories, connections, and plugins from the channel's Configure page.

## Choose the model for a scope

The **Model** setting determines which model a scope's new channel sessions start on. For your whole organization, it's the **Model** row on the main [`claude.ai/admin-settings/claude-tag`](https://claude.ai/admin-settings/claude-tag) page. For a workspace or channel, it's on the **General** tab of that scope's page on the **Channels** tab under **Claude's access**.

The options are the models your organization allows, such as Opus and Sonnet models, regardless of any individual member's own model access. The picker also lists model families. A scope set to a family option starts sessions on the newest model of that family your organization allows, and moves to a newer one automatically when your organization gets it.

A workspace or channel without its own setting shows **Inherit** and takes the model from its parent, and a channel's setting overrides its workspace's. The line under the setting names the model the scope uses and which scope it comes from.

To keep sessions on a model you chose, set a specific model in the organization's **Model** row rather than choosing a family option or leaving it unset; every scope without an override then follows it.
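
The inheritance and family rules can be sketched as a walk from the narrowest scope to the widest. The model names, family keys, and function are hypothetical, `None` stands in for **Inherit**, and the sketch assumes each family's allowed models are listed oldest to newest.

```python
from typing import Optional

# Hypothetical families and model names, ordered oldest to newest (assumption).
ALLOWED = {"opus": ["opus-a", "opus-b"], "sonnet": ["sonnet-a"]}


def resolve_model(
    channel: Optional[str], workspace: Optional[str], organization: Optional[str]
) -> Optional[tuple[str, str]]:
    """Return (model, scope it comes from), or None if no scope sets a model."""
    scopes = (("channel", channel), ("workspace", workspace), ("organization", organization))
    for scope, setting in scopes:
        if setting is None:  # Inherit: move on to the parent scope.
            continue
        if setting in ALLOWED:  # A family option resolves to its newest allowed model.
            return ALLOWED[setting][-1], scope
        return setting, scope  # A specific model is used as set.
    return None


print(resolve_model(None, None, "opus-a"))          # ('opus-a', 'organization')
print(resolve_model(None, "opus", "sonnet-a"))      # ('opus-b', 'workspace')
print(resolve_model("sonnet-a", "opus", "opus-a"))  # ('sonnet-a', 'channel')
```

Appending a newer model to `ALLOWED["opus"]` changes the second result but not the first, which is the difference between a family option and a specific model.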

When you change the setting, new sessions start on the new model. A thread already underway switches to it at the next message anyone posts there, unless someone in that thread has already had Claude switch models. The footer of each Claude reply in Slack names the model that handled it, so you can confirm what a scope is running.

Channel members can also change the model from Slack. Asking Claude in a thread switches that thread, and asking it to make a model the channel default changes this setting for the channel, unless the scope's [Channel member edits](/docs/claude-tag/admins/attach-to-scope#restrict-who-can-set-channel-instructions) setting is **Block**. See [choose the model Claude Tag uses](/docs/claude-tag/users/models).
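
A minimal sketch of how running threads react to these changes follows. The classes, methods, and model names are hypothetical, and `edits_blocked` stands in for **Channel member edits** being set to **Block**.

```python
from dataclasses import dataclass


@dataclass
class Channel:  # Hypothetical stand-in for a channel's settings.
    model: str
    edits_blocked: bool = False

    def member_sets_default(self, model: str) -> bool:
        """Change the channel default unless member edits are blocked."""
        if self.edits_blocked:
            return False
        self.model = model
        return True


@dataclass
class Thread:  # Hypothetical stand-in for a thread already underway.
    channel: Channel
    model: str
    switched: bool = False

    def ask_to_switch(self, model: str) -> None:
        """Switch this thread only, and remember that someone did so."""
        self.model = model
        self.switched = True

    def post_message(self) -> str:
        """Pick up the channel's current model unless the thread was switched."""
        if not self.switched:
            self.model = self.channel.model
        return self.model


channel = Channel("model-a")
following, pinned = Thread(channel, "model-a"), Thread(channel, "model-a")
pinned.ask_to_switch("model-c")
channel.member_sets_default("model-b")

print(following.post_message())  # model-b
print(pinned.post_message())     # model-c
```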

### Models your organization allows

On the Team plan, Claude Tag doesn't apply the [`availableModels` allowlist](https://code.claude.com/docs/en/model-config#restrict-model-selection) from your Claude Code [server-managed settings](https://code.claude.com/docs/en/server-managed-settings), and on the Enterprise plan it applies the allowlist in only some organizations.

* **Where the allowlist doesn't apply**: Claude offers your organization's full Claude Tag model list, both when someone asks it to switch and in the model selector for direct messages. It starts sessions on a scope's **Model** setting without checking that model against the allowlist. The **Model** picker in admin settings still lists only allowed models.
* **Where the allowlist applies**: sessions in a channel run as the [agent identity](/docs/claude-tag/concepts/agent-identity) you provisioned and without your server-managed settings. When someone in a channel asks Claude to switch models, Claude may decline a model outside the allowlist, though that check doesn't always run. In one-to-one direct messages from a member whose linked Claude account belongs to your organization, Claude runs on that member's own account, which receives your allowlist; see [Restrict model selection](https://code.claude.com/docs/en/model-config#restrict-model-selection) for what happens to a model the allowlist blocks.

In either case, Claude Tag offers only the models it supports, so a model your allowlist includes can be absent in Slack.
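
For the case where the allowlist doesn't apply, the lists can be pictured as sets. The model names are hypothetical.

```python
# Hypothetical model names.
claude_tag_models = {"model-a", "model-b", "model-c"}  # The organization's Claude Tag list.
allowlist = {"model-a", "model-b", "model-x"}          # The availableModels entries.

# Where the allowlist doesn't apply, Slack offers the full Claude Tag list.
offered_in_slack = claude_tag_models
# An allowlisted model that Claude Tag doesn't support never appears in Slack.
absent_in_slack = allowlist - claude_tag_models

print(sorted(offered_in_slack))  # ['model-a', 'model-b', 'model-c']
print(sorted(absent_in_slack))   # ['model-x']
```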

On the Enterprise plan, turning a model off for the whole organization on your **Models** page removes it from the lists in Slack, and Claude declines requests to switch to it. If you turn off the model a scope's **Model** setting names, Claude starts that scope's sessions on a fallback model that's still on, and declines only when every fallback is off too. The footer of the first reply names the model that served it.
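
The fallback behavior can be sketched as picking a model that's still on. The function and model names are hypothetical, and the sketch uses a single fallback.

```python
from typing import Optional


def starting_model(configured: str, fallback: str, turned_off: set[str]) -> Optional[str]:
    """Return the model a session starts on, or None when Claude declines."""
    # The fallback is used when the configured model is turned off.
    for model in (configured, fallback):
        if model not in turned_off:
            return model
    return None


# Hypothetical model names.
print(starting_model("model-a", "model-b", set()))                   # model-a
print(starting_model("model-a", "model-b", {"model-a"}))             # model-b
print(starting_model("model-a", "model-b", {"model-a", "model-b"}))  # None
```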

Claude also relies on two models in Slack even when no scope's **Model** setting names them. On the Enterprise plan, keep both turned on under **Model access** on your [**Models**](https://claude.ai/admin-settings/models) page:

* **Claude Sonnet 5**: in channel sessions and routines, a permission checker reviews each action Claude is about to take, and that checker runs on Claude Sonnet 5. While the model is off, the checker blocks actions it would otherwise allow, such as API calls, unless an [auto mode allow rule](#auto-mode-allow-rules) names them.
* **Claude Opus 5**: tasks that use a member's [personal connectors](/docs/claude-tag/concepts/personal-connectors#admin-controls-for-personal-connectors) go through checks that run on Claude Opus 5, whichever model the member's thread runs on. While the model is off, Claude declines those tasks.
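
Before turning models off, you could check a planned list against these two dependencies. This is a minimal sketch that assumes you type in the planned list yourself; the function is hypothetical and doesn't read your settings.

```python
# What stops working while each model is off, summarized from the list above.
DEPENDENCIES = {
    "Claude Sonnet 5": "the checker blocks actions that no auto mode allow rule names",
    "Claude Opus 5": "Claude declines tasks that use personal connectors",
}


def side_effects(planned_on: set[str]) -> dict[str, str]:
    """Hypothetical helper: map each missing dependency to its effect in Slack."""
    return {model: effect for model, effect in DEPENDENCIES.items() if model not in planned_on}


# Assumption: this set is entered by hand from the Models page.
print(side_effects({"Claude Sonnet 5"}))
# {'Claude Opus 5': 'Claude declines tasks that use personal connectors'}
```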

### Allow fast mode

[Fast mode](/docs/claude-tag/users/models#run-a-thread-in-fast-mode) gives a thread faster output at a higher cost per token. Claude in Slack and Claude Code share one fast mode setting, so turning it on allows fast mode in both. The setting is off by default on the Team and Enterprise plans.

To allow fast mode, an Owner goes to [**Organization settings > Claude Code**](https://claude.ai/admin-settings/claude-code) and turns on the **Fast mode** toggle under **Capabilities**. Fast mode draws from usage credits, so also turn those on at [**Organization settings > Usage**](https://claude.ai/admin-settings/usage). For an organization billed through AWS Marketplace, the toggle is locked.

Turning the toggle on has these effects in Slack:

* **Speed**: every session starts at standard speed until someone turns fast mode on for it, and no per-channel setting starts sessions in fast mode
* **Who turns it on**: any member who can message Claude in a channel can turn fast mode on for a thread there by sending [`@Claude !fast`](/docs/claude-tag/users/commands#turn-fast-mode-on-or-off)
* **Model**: when a thread is on a model other than Opus, such as Sonnet, `!fast` moves it to the newest Opus model among the [models your organization allows](#models-your-organization-allows), and the thread stays on that model after `!fast off`
* **Cost**: a channel thread in fast mode bills to your organization like other [channel work](/docs/claude-tag/admins/set-spend-limit#how-claude-tag-usage-is-billed), at the [fast mode rates](https://code.claude.com/docs/en/fast-mode#understand-the-cost-tradeoff)
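
The speed and model effects above can be sketched as a small state change per thread. The class and model names are hypothetical, and the sketch covers an organization whose toggle is on.

```python
from dataclasses import dataclass

# Hypothetical Opus models the organization allows, oldest to newest.
ALLOWED_OPUS = ["opus-a", "opus-b"]


@dataclass
class Thread:  # Hypothetical stand-in for one Slack thread.
    model: str
    fast: bool = False  # Every session starts at standard speed.

    def command(self, text: str) -> None:
        if text == "!fast":
            if self.model not in ALLOWED_OPUS:
                self.model = ALLOWED_OPUS[-1]  # Move to the newest allowed Opus model.
            self.fast = True
        elif text == "!fast off":
            self.fast = False  # The model is left as it is.


thread = Thread("sonnet-a")
thread.command("!fast")
thread.command("!fast off")
print(thread)  # Thread(model='opus-b', fast=False)
```

The thread ends at standard speed but stays on Opus, so returning to the earlier model takes a separate request to switch.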

## Configure the environment for a scope

Claude runs every channel session in a sandbox that starts with a standard set of tools. When a channel's work needs something that sandbox doesn't have, such as a language runtime, a database client, a set of environment variables, or broader web access, give the channel an environment. An environment is an [organization-shared cloud environment](https://code.claude.com/docs/en/cloud-environments#organization-shared-environments): you create it once, then choose it on a scope, meaning a channel, a workspace, or the **Slack** page for your whole organization. Both steps take an Owner; a [channel manager](/docs/claude-tag/admins/restrict-access#delegate-channel-setup-to-channel-managers) can't change a channel's environment.

### Decide what goes in the environment

An environment carries a setup script, environment variables, and a network access level. Not everything a channel needs belongs there, so match each need to its place before you create one:

| What the channel needs | Where to put it |
| :- | :- |
| A tool installed before Claude starts, such as a runtime or a database client | The environment's setup script, a Bash script whose installs are on disk before Claude starts work |
| A value every session should see, such as a deployment target or a feature flag | The environment's environment variables, as `KEY=value` pairs, one per line |
| Web access without a credential | The environment's network access level; see [broad web access through the environment](/docs/claude-tag/admins/add-connections#broad-web-access-through-the-environment) |
| An API key, token, or other credential | A [connector](/docs/claude-tag/admins/add-connections), never an environment variable |
| Setup for one repository, such as installing its dependencies | That repository's `CLAUDE.md`; see [install project dependencies](/docs/claude-tag/admins/configure-github#install-project-dependencies) |

Keep credentials out of environment variables because every session on the environment reads them and Claude can print them. A connector stores the credential outside the sandbox and attaches it to matching requests at the network layer; [Agent Proxy](/docs/claude-tag/concepts/agent-identity#agent-proxy) describes how. A connector in a bundle also travels with that bundle, so you choose channel by channel which sessions can use it.

Repository-specific setup goes in `CLAUDE.md` so the people who maintain the repository keep it current. Claude reads the file when it starts work in that repository.
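
One way to catch a misplaced credential is to check a draft of the variables before you save it. This sketch parses `KEY=value` pairs, one per line, and flags names that look like secrets. The variable names, helper functions, and keyword list are hypothetical, and a name check like this misses secrets stored under innocuous names.

```python
import re

# Assumption: credential names usually contain one of these words.
SECRET_HINT = re.compile(r"KEY|TOKEN|SECRET|PASSWORD", re.IGNORECASE)


def parse_variables(text: str) -> dict[str, str]:
    """Parse KEY=value lines, skipping blank ones."""
    variables = {}
    for line in text.splitlines():
        line = line.strip()
        if not line:
            continue
        key, separator, value = line.partition("=")  # Split on the first "=" only.
        if not separator or not key:
            raise ValueError(f"expected KEY=value, got {line!r}")
        variables[key] = value
    return variables


def likely_credentials(variables: dict[str, str]) -> list[str]:
    """Return the names that probably belong in a connector instead."""
    return [key for key in variables if SECRET_HINT.search(key)]


# Hypothetical draft: a deployment target, a feature flag, and a misplaced key.
draft = """DEPLOY_TARGET=staging
NEW_CHECKOUT_FLAG=on
METRICS_API_KEY=placeholder
"""
print(likely_credentials(parse_variables(draft)))  # ['METRICS_API_KEY']
```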

### Create the environment and choose it on a scope

You create the environment and choose it on a scope on two different admin pages. Choose it on a channel to change only that channel's sessions, on a workspace to cover every channel in the workspace where you haven't chosen one, or on the **Slack** page to cover every workspace. To cover only channels whose names match a pattern, such as `inc-*`, [use a channel rule](/docs/claude-tag/admins/attach-to-scope#set-the-environment-for-channels-by-name), which takes precedence over the **Environment** setting of the workspace or **Slack** page the rule belongs to.

**1. Create the environment**

From the **Cloud environments** page in [admin settings](https://claude.ai/admin-settings), add an [organization-shared environment](https://code.claude.com/docs/en/cloud-environments#organization-shared-environments) and fill in its setup script, environment variables, and network access level.

**2. Set the scope's environment**

Go to [**Claude's access > Channels**](https://claude.ai/admin-settings/claude-tag?access=channels) and open the scope's page (**Slack** for the whole organization). On its **Advanced** tab, pick the environment in **Environment** under **Sessions**.

**3. Confirm the environment in a new thread**

Start a fresh thread in the channel and ask Claude to use what you added, such as running the tool your setup script installed. Threads already underway keep the environment they started on, so an existing thread won't show the change.
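
For example, you could ask Claude to run a short check like this one in the new thread. It's a minimal sketch that assumes Python is available in the sandbox; `psql` and `DEPLOY_TARGET` are hypothetical stand-ins for a tool your setup script installs and a variable you set.

```python
import os
import shutil


def missing_setup(tools: list[str], variables: list[str]) -> list[str]:
    """Hypothetical helper: list tools not on PATH and variables that aren't set."""
    missing = [f"tool: {tool}" for tool in tools if shutil.which(tool) is None]
    missing += [f"variable: {name}" for name in variables if name not in os.environ]
    return missing


# Hypothetical names: replace them with what your environment provides.
print(missing_setup(["psql"], ["DEPLOY_TARGET"]) or "nothing missing")
```

The check reports names only, so it doesn't print any variable's value into the channel.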

> [!WARNING]
>
> If you choose a [self-hosted environment](https://code.claude.com/docs/en/self-hosted-environments), give each session its own container. Run each runner process in a fresh container or VM that's destroyed when the process exits, with `--capacity 1` and the default `--drain-grace-sec 0`, and don't reuse a filesystem between runner restarts.
>
> Shared containers leave behind session transcripts and Claude Tag memory, including memory from private channels and [group DMs](/docs/claude-tag/users/group-dms). A later session on the same container or disk can read and change them. To prevent this risk, Anthropic strongly recommends one fresh container or VM per session, as described in [Harden your deployment](https://code.claude.com/docs/en/self-hosted-environments-deploy#harden-your-deployment).
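
As a sketch of that setup, assuming Docker as the container runtime, the code below builds a command for one throwaway container per runner process. Only `--capacity 1` and `--drain-grace-sec 0` come from the warning. The image name is a hypothetical placeholder, `self-hosted-runner` is the command from the deployment guide's Docker Compose recipe, and a real deployment needs whatever other options its runner requires, such as `--environment-secret-file`.

```python
import shlex


def runner_command(image: str, runner: str) -> list[str]:
    """Build a docker command for a single-use runner container (illustrative only)."""
    return [
        "docker", "run",
        "--rm",  # Remove the container when the process exits.
        # No -v or --mount option, so no host path or named volume carries over.
        image,
        runner,
        "--capacity", "1",
        "--drain-grace-sec", "0",
    ]


# Hypothetical image name.
command = runner_command("example-runner-image", "self-hosted-runner")
print(shlex.join(command))
# docker run --rm example-runner-image self-hosted-runner --capacity 1 --drain-grace-sec 0
```

A supervisor would run this command again after each exit, so each restart gets a new container rather than reusing the old one.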

### Which environment a channel's sessions use

When a session starts, Claude checks the following sources in order and uses the first environment it finds. It skips the channel rule steps (2 and 4) in two cases: in [conversations that don't use rules](/docs/claude-tag/admins/attach-to-scope#which-sessions-use-an-environment-set-by-name), such as Slack Connect channels, and when the setting a rule would replace is a self-hosted environment that's limited to some members or has been deleted.

1. The channel's **Environment** setting. A public code channel (a Slack channel dedicated to one piece of work) without its own uses the setting of the channel it was started from.
2. The environment of a [channel rule](/docs/claude-tag/admins/attach-to-scope#set-the-environment-for-channels-by-name) on the workspace that matches the channel's name
3. The workspace's **Environment** setting
4. The environment of a channel rule for all workspaces that matches the channel's name
5. The **Environment** setting on the **Slack** page
6. The [organization's default environment](https://code.claude.com/docs/en/cloud-environments#the-default-environment), which an Owner chooses under **Cloud sessions** at [`claude.ai/admin-settings/claude-code`](https://claude.ai/admin-settings/claude-code)

A channel rule doesn't replace a self-hosted environment that's limited to some members. If a matching channel would otherwise use such an environment from the workspace's or **Slack** page's setting, new sessions start in that environment. A rule also doesn't replace the setting when its self-hosted environment has been deleted, so new sessions can't start until you change the setting.

If you haven't chosen an environment on a scope, its picker shows **Organization default**, but sessions there may still run on an environment you chose in a channel rule, on the workspace, or on the **Slack** page. In a channel where Claude runs with [channel-only access](/docs/claude-tag/admins/restrict-access#how-channel-only-works) because a guest is present, sessions run on the standard environment regardless of these settings. If a channel's sessions aren't on the environment you expect, see [channel sessions use the wrong environment](/docs/claude-tag/admins/troubleshooting#channel-sessions-use-the-wrong-environment-or-can%E2%80%99t-find-one).
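
The lookup order can be sketched as a first-match search. All names here are hypothetical. The caller passes the environment of a rule that matches the channel's name, and, for a public code channel without its own setting, the originating channel's setting.

```python
from dataclasses import dataclass
from typing import Optional


@dataclass(frozen=True)
class Env:  # Hypothetical stand-in for a cloud environment.
    name: str
    blocks_rules: bool = False  # Self-hosted, and limited to some members or deleted.


STANDARD = Env("standard")


def resolve_environment(
    org_default: Env,
    channel_env: Optional[Env] = None,
    workspace_rule_env: Optional[Env] = None,
    workspace_env: Optional[Env] = None,
    global_rule_env: Optional[Env] = None,
    slack_env: Optional[Env] = None,
    uses_rules: bool = True,
    channel_only: bool = False,
) -> Env:
    if channel_only:  # A guest is present, so the other settings don't apply.
        return STANDARD
    # The setting a matching channel would otherwise use decides whether rules run.
    otherwise = workspace_env or slack_env
    rules_on = uses_rules and not (otherwise and otherwise.blocks_rules)
    steps = (
        channel_env,                               # Step 1
        workspace_rule_env if rules_on else None,  # Step 2
        workspace_env,                             # Step 3
        global_rule_env if rules_on else None,     # Step 4
        slack_env,                                 # Step 5
        org_default,                               # Step 6
    )
    return next(env for env in steps if env is not None)


default, shared = Env("org-default"), Env("workspace-env")
incident = Env("incident-env")  # From a workspace rule for inc-*.

# A channel whose name matches the rule.
print(resolve_environment(default, workspace_rule_env=incident, workspace_env=shared).name)
# incident-env
# A channel whose name matches no rule.
print(resolve_environment(default, workspace_env=shared).name)
# workspace-env
```

A deleted self-hosted environment is still returned by this lookup, which mirrors why new sessions can't start until you change the setting.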

## Auto mode allow rules

Sessions run in [auto mode](https://code.claude.com/docs/en/permission-modes#eliminate-prompts-with-auto-mode), where Claude's permission checker reviews each action Claude is about to take and can flag or stop it. When you add an auto mode allow rule to a scope, you pre-approve one action in that scope's sessions, so Claude runs it there without the checker stopping it. The checker keeps reviewing every other action.

A rule is a plain sentence that describes work you approve in the scope, such as "Deploying to our staging cluster from a session in this channel is a normal, approved workflow." To add one:

1. Go to [**Claude's access > Channels**](https://claude.ai/admin-settings/claude-tag?access=channels) and open the page of the scope you want to change: **Slack** for the whole organization, a workspace, or a channel.
2. Open the page's **Advanced** tab and find **Auto mode allow rules** under **Sessions**.
3. Select **Add rule** and write the rule as one plain sentence.

The rules list has three properties:

* **Limits:** a scope holds up to 50 rules, and each rule can be up to 1,024 characters
* **Inheritance:** rules you set on a workspace or on the [**Slack** page](/docs/claude-tag/admins/attach-to-scope#how-scopes-inherit) (the organization-wide root) carry down to the channels beneath, the way [custom instructions](/docs/claude-tag/admins/attach-to-scope#custom-instructions) stack. A channel's own rules add to those and never replace them, so put a rule on a single channel's scope to pre-approve an action there without changing any other channel.
* **Access:** you edit the list with the same admin access as the scope's other **Advanced** settings
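
The limits and inheritance can be sketched as follows. The helpers and the organization-wide sample rule are hypothetical.

```python
MAX_RULES_PER_SCOPE = 50
MAX_RULE_LENGTH = 1024


def add_rule(scope_rules: list[str], rule: str) -> None:
    """Hypothetical helper: append a rule if it fits the scope's limits."""
    if len(scope_rules) >= MAX_RULES_PER_SCOPE:
        raise ValueError("this scope already holds 50 rules")
    if len(rule) > MAX_RULE_LENGTH:
        raise ValueError("a rule can be up to 1,024 characters")
    scope_rules.append(rule)


def effective_rules(organization: list[str], workspace: list[str], channel: list[str]) -> list[str]:
    """Rules stack: a channel's rules add to inherited ones and never replace them."""
    return [*organization, *workspace, *channel]


organization: list[str] = []
workspace: list[str] = []
deploy_channel: list[str] = []

# Hypothetical rule set on the Slack page, so every channel inherits it.
add_rule(organization, "Reading our status page through its API is approved.")
add_rule(
    deploy_channel,
    "Deploying to our staging cluster from a session in this channel is a normal, approved workflow.",
)

print(len(effective_rules(organization, workspace, deploy_channel)))  # 2
print(len(effective_rules(organization, workspace, [])))              # 1
```

The second channel inherits only the organization's rule, so the deployment approval stays in the channel that needs it.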

> [!WARNING]
>
> Once you add an allow rule, Claude runs the actions it names in every channel the scope covers without anyone approving them in the moment. Keep each rule narrow: name the tool, the action, and the environment it allows, and put rules that unlock sensitive systems on the narrowest scope that needs them.

## Name, handle, and avatar of the Claude app

The Claude app's name, @-handle, and avatar in Slack are the same in every workspace; there is no rename or rebrand setting.

## Related resources

* [Settings map](/docs/claude-tag/concepts/settings-map): every settings surface, including spend limits and personal connectors
* [What Claude Tag remembers](/docs/claude-tag/users/memory): how channel instructions are stored, shared, and corrected
* [Good habits for working with Claude Tag](/docs/claude-tag/users/good-habits): phrasings that make recurring output consistent
* [How agent identity works](/docs/claude-tag/concepts/agent-identity): why access is set per channel