# What the Claude Slack app can access
Source: https://claude.com/docs/claude-tag/admins/for-slack-admins

What the Claude app reads and posts in Slack, the OAuth scopes it requests, and what installing it does not grant. Written for the Slack admin approving the install.

You're approving the Claude app install for someone who's setting up Claude Tag. This page covers what the app can do in your Slack workspace. The rest of setup happens on their side, in the Claude console; you don't need a Claude account.

## Where Claude reads and posts

Claude reads and posts only in channels it has been added to, and in direct messages. Any workspace member who opens a direct message with Claude receives its welcome message, whether or not they've linked a Claude account. Installing the app does not add it to any channel.

A member can add Claude to a channel in any of these ways:

* Invite it with `/invite @Claude` in the channel
* Select **Add to channel** on a channel Claude suggests in a direct message. Claude's welcome message, the introduction it posts when a member first opens a direct message with it, suggests public channels this way.
* Select **Approve and post** on a message Claude drafts in a direct message for a public channel it isn't a member of. When the member approves, Claude posts the message and joins that channel. [What Claude can do in other channels](/docs/claude-tag/concepts/how-it-works#what-claude-can-do-in-other-channels) covers the flow.
* Select a channel in a weekly suggestion message. About once a week, Claude sends the person who connected the workspace a direct message that suggests public channels to add it to. That person can stop the suggestions from any of those messages.

Claude picks the channels to suggest from public channel names, topics, and purposes, and from public-channel search. Claude doesn't join a channel to evaluate it.

A Claude organization Owner can also set [auto-join channel patterns](/docs/claude-tag/admins/restrict-access#block-or-auto-join-channels-by-name), so Claude joins a public channel whose name matches when the channel is created or renamed. When an Owner adds a [channel-name prefix for on-call](/docs/claude-tag/admins/setup-oncall#channels-claude-joins), Claude also joins matching public channels that already exist.
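
The two name-based rules differ in when they fire. Here is a minimal sketch of one reading of that difference, not Claude's actual code. The function, the event labels, and the channel names are hypothetical.

```python
from fnmatch import fnmatchcase


def joins_automatically(name, is_public, event, patterns=(), oncall_prefixes=()):
    """Hypothetical model of the name-based join rules.

    event is a label made up for this sketch: "created", "renamed", or "rule_added"
    (the rule was added while the channel already existed).
    """
    if not is_public:
        return False  # both rules cover public channels only

    # On-call prefixes reach existing channels (up to 20 of them). They also
    # apply on create and rename, so the event is not checked here.
    if any(name.startswith(prefix) for prefix in oncall_prefixes):
        return True

    # Auto-join patterns fire when a channel is created or renamed.
    # Patterns use a * wildcard, as in inc-*.
    if event in ("created", "renamed"):
        return any(fnmatchcase(name, pattern) for pattern in patterns)

    return False


# Hypothetical channels that existed before the rule was added.
print(joins_automatically("proj-atlas", True, "rule_added", patterns=["proj-*"]))       # False
print(joins_automatically("inc-1234", True, "rule_added", oncall_prefixes=["inc-"]))    # True
```

On this reading, a new on-call prefix can produce several joins at once, while a new pattern produces none until a matching channel is created or renamed.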

When a member selects **Add to channel** or **Approve and post**, picks a channel in a suggestion message, or an auto-join pattern matches, Claude adds itself to that channel using its `channels:join` scope. Slack's audit log records the join as the Claude app, with no inviter shown; neither the member's selection nor the matched pattern is visible in Slack's log. If you see a join in the audit log that no one can explain, a member selected one of these buttons or an auto-join pattern matched. Outside these paths, Claude does not join channels on its own.
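
Because the log leaves out the trigger, you can narrow down the cause of a join but not read it directly. The sketch below shows one way to triage an entry. The record fields (`inviter`, `is_public`) and the `matches_name_rule` flag are hypothetical stand-ins, not Slack's audit log schema; you would get the name rules from the Claude organization's Owner.

```python
def possible_join_causes(entry, matches_name_rule):
    """List what could explain a Claude join.

    entry is a hypothetical, simplified record, not Slack's real schema.
    matches_name_rule says whether the channel name fits an Owner's rule.
    """
    if entry.get("inviter"):
        return ["invited by a member"]

    if not entry["is_public"]:
        # channels:join covers public channels only, so a self-join
        # cannot explain this entry.
        return []

    # The log never shows a member's selection, so it cannot be ruled out.
    causes = ["member selection"]
    if matches_name_rule:
        causes.append("name rule matched")
    return causes


print(possible_join_causes({"inviter": None, "is_public": True}, True))
# ['member selection', 'name rule matched']
```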

Claude can read a channel's full history only after it has been added there. Workspace search can still surface public-channel content to Claude, as it can for any app with the search scope.

In a Slack Connect channel (shared with another company), Claude answers only where an Owner or a Claude Tag admin of your Claude organization has [turned it on](/docs/claude-tag/admins/restrict-access#slack-connect-channels), and then with [limited access](/docs/claude-tag/admins/restrict-access#what-access-claude-has-in-a-slack-connect-channel).
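
The reading and posting rules in this section can be sketched as two small checks. This is a simplified model with hypothetical names, not Claude's implementation; it does not try to describe what limited access removes in a Slack Connect channel.

```python
from dataclasses import dataclass


@dataclass(frozen=True)
class Conversation:
    """Hypothetical description of a Slack conversation."""
    kind: str                      # assumed labels: "dm", "public", "private"
    claude_is_member: bool = False
    slack_connect: bool = False    # shared with another company
    connect_enabled: bool = False  # turned on by an Owner or Claude Tag admin


def readable(c):
    """What Claude can read, ignoring any extra Slack Connect limits."""
    if c.kind == "dm" or c.claude_is_member:
        return "full history"
    if c.kind == "public":
        return "search results only"
    return "nothing"


def reply_mode(c):
    """Whether Claude can answer, and with what level of access."""
    if c.kind != "dm" and not c.claude_is_member:
        return "none"  # Claude posts only where it has been added
    if c.slack_connect:
        return "limited" if c.connect_enabled else "none"
    return "normal"


unjoined = Conversation(kind="public")
print(readable(unjoined), "/", reply_mode(unjoined))  # search results only / none
```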

## Requested scopes

The app requests bot scopes for reading and posting in channels it's a member of, reactions, files, canvases, user lookup, and public-channel search. Slack's install consent screen shows the full current list; treat that as the canonical reference, since the set can change between releases.

Slack admins commonly ask about two scopes:

* `channels:join` lets Claude add itself to a public channel when a member selects one of its suggested-channel buttons, when a member approves a message it drafted in a direct message for that channel, or when the channel's name matches an [auto-join channel pattern](/docs/claude-tag/admins/restrict-access#block-or-auto-join-channels-by-name) an admin set. It cannot join private channels this way.
* `users:read.email` lets Claude read a member's profile email. Claude uses it for checks such as the email domain when a member connects their Claude account. It does not connect accounts; a member still runs the Connect step in Slack.
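
Since the scope set can change between releases, it may help to compare what you approved last time with what is requested now. A minimal sketch, assuming you keep your own record of scope names: `channels:join` and `users:read.email` come from this page, while the helper and the `example:` scopes are hypothetical placeholders.

```python
def diff_scopes(approved, requested):
    """Hypothetical helper: report scopes added or removed since approval."""
    approved, requested = set(approved), set(requested)
    return {
        "added": sorted(requested - approved),    # review these before approving
        "removed": sorted(approved - requested),  # no longer requested
    }


# The "example:" entries are placeholders, not real Slack scopes.
last_approved = ["channels:join", "users:read.email", "example:old"]
now_requested = ["channels:join", "users:read.email", "example:new"]

print(diff_scopes(last_approved, now_requested))
# {'added': ['example:new'], 'removed': ['example:old']}
```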

## What installing does not grant

Installing the app does not give Claude credentials for GitHub, Google Drive, a data warehouse, or any other system. An Owner or a [Claude Tag admin](/docs/claude-tag/admins/restrict-access#delegate-claude-tag-administration) of the Claude organization provisions those separately, and they are stored on Anthropic's side rather than in Slack.

Claude responds when @-mentioned and may also respond to other messages that it judges warrant a reply.

## After you install

Post `@Claude connect` in a channel with no other text, or send `connect` on its own in a direct message with Claude. Give the code Claude returns to whoever asked you to install the app. That code pairs your workspace with their Claude organization and expires after 15 minutes.

If you post in a channel, pick one that belongs only to your workspace, because Claude can decline to reply in [guest and shared channels](/docs/claude-tag/admins/troubleshooting#guest-and-shared-channels).
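
The message format and the 15-minute window can be sketched as follows. The helper names and the timestamp are hypothetical.

```python
from datetime import datetime, timedelta, timezone

CODE_LIFETIME = timedelta(minutes=15)  # stated lifetime of the pairing code


def is_connect_message(text, in_dm):
    """Hypothetical check that the message is the command and nothing else."""
    expected = "connect" if in_dm else "@Claude connect"
    # Send the command with no other text.
    return text.strip() == expected


def code_expires_at(issued_at):
    """Time after which the code no longer works."""
    return issued_at + CODE_LIFETIME


print(is_connect_message("@Claude connect please", in_dm=False))  # False

issued = datetime(2025, 1, 6, 9, 50, tzinfo=timezone.utc)  # hypothetical time
print(code_expires_at(issued).strftime("%H:%M"))  # 10:05
```

The window is short, so request the code when the person setting up Claude Tag is ready to use it.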

## If you uninstall the app

Uninstalling the Claude app from your workspace removes it from Slack and deletes the workspace's Claude data on Anthropic's side, the same way [disconnecting the workspace](/docs/claude-tag/admins/workspaces#revoke-a-pairing) from the Claude console does. What Claude posted in Slack, such as messages, canvases, and files, stays in Slack under your workspace's own retention settings.

On Enterprise Grid, that deletion applies when the app was installed on an individual workspace and you uninstall it there. If the Grid is connected to Claude and an org-wide installation also includes that workspace, Claude keeps working there and the data might not be deleted:

* To have the data deleted, ask a Slack Org Owner or Org Admin to remove the workspace from the org-wide installation before you uninstall.
* To keep the data, leave the workspace's own installation in place.

Removing an org-wide installation, from the whole Grid or from one of its workspaces, doesn't delete data on its own. To delete that data, ask an Owner of the Claude organization to disconnect the Grid in its Claude Tag settings.
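
The Enterprise Grid cases can be sketched as a small decision function. The function, action labels, and parameter names are hypothetical; the sketch only restates the outcomes described in this section for the data on Anthropic's side.

```python
def claude_data_outcome(action, grid_connected=False, in_org_wide_install=False):
    """Hypothetical summary of what happens to data on Anthropic's side."""
    if action == "uninstall_from_workspace":
        # An org-wide installation keeps Claude working in the workspace.
        if grid_connected and in_org_wide_install:
            return "might not be deleted"
        return "deleted"
    if action == "remove_org_wide_install":
        return "not deleted"  # removal alone does not delete data
    if action == "disconnect_grid":
        return "deleted"      # done by an Owner of the Claude organization
    raise ValueError(f"unknown action: {action}")


# Uninstalling while the org-wide installation still includes the workspace.
print(claude_data_outcome("uninstall_from_workspace", True, True))   # might not be deleted
# Uninstalling after the workspace was removed from the org-wide installation.
print(claude_data_outcome("uninstall_from_workspace", True, False))  # deleted
```

The two calls differ only in `in_org_wide_install`, which is why the order matters: remove the workspace from the org-wide installation first, then uninstall.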

## Related resources

* [Security and data handling](/docs/claude-tag/concepts/security-and-data): where credentials are stored and what leaves your workspace
* [Pair your Slack workspace](/docs/claude-tag/admins/setup-overview#pair-your-slack-workspace): what the Claude organization's Owner does with the code you send