# Use Claude Tag at a healthcare organization
Source: https://claude.com/docs/claude-tag/admins/healthcare

Claude Tag is not covered by Anthropic's Business Associate Agreement. Configure it so protected health information never reaches a channel, direct message, or tool Claude can read: limit Claude to approved channels, turn off direct messages, and connect only PHI-free tools. This page also covers what to do if PHI is posted where Claude can read it.

Claude Tag, the Claude app that works in your Slack channels, is not covered by Anthropic's Business Associate Agreement (BAA). A healthcare organization can use it for work that doesn't involve protected health information (PHI) by configuring it so that PHI never enters a channel, direct message, or connected tool that Claude can read.

If your Claude organization has the [HIPAA configuration](https://support.claude.com/en/articles/17318731) applied to Claude Code (local mode) and Cowork (local mode), Claude Tag isn't available in that organization. [Plan and organization requirements](#plan-and-organization-requirements) describes the alternative.

This page is for the Claude organization's Owners and the compliance lead deciding where Claude works. It describes how to configure Claude Tag so PHI stays out of Claude's reach. It is not legal advice. Review your setup with your legal and compliance teams before you turn Claude on.

## What Claude can read in Slack

Claude reads Slack with the same visibility a member of your workspace has. In a Slack workspace connected to your Claude organization, Claude can:

* Read and post in the channels it has been added to
* Search every public channel by keyword, including public channels it hasn't been added to. [No admin setting turns this search off entirely](/docs/claude-tag/admins/restrict-access#controls-that-aren%E2%80%99t-available), but an Owner can [limit it to channels Claude is in](/docs/claude-tag/admins/restrict-access#limit-which-channels-claude-can-search).
* Read a private channel only after someone in that channel invites it

Claude never searches private channels. In a [Slack Connect channel](/docs/claude-tag/admins/restrict-access#slack-connect-channels) (a channel your workspace shares with another company), Claude replies only where an Owner or a Claude Tag admin of your Claude organization has turned it on, and then with [limited access](/docs/claude-tag/admins/restrict-access#what-access-claude-has-in-a-slack-connect-channel).

Because Claude's keyword search reaches every public channel by default, a healthcare organization must keep PHI out of all public channels in the connected workspace, not only the channels where Claude responds. Keep PHI out of any private channel Claude has been invited to as well.
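
If you keep an inventory of your channels, this rule can be applied mechanically. The following is a minimal sketch of the default behavior (search not limited by an Owner). The `Channel` record, the function names, and the channel names are hypothetical and are not part of any Slack or Claude Tag API.

```python
from dataclasses import dataclass
from typing import Optional


# Hypothetical inventory record, not a Slack or Claude Tag API object.
@dataclass(frozen=True)
class Channel:
    name: str
    is_private: bool
    claude_is_member: bool  # added to the channel or invited to it


def exposure(channel: Channel) -> Optional[str]:
    """Return how Claude could reach the channel's messages by default."""
    if channel.claude_is_member:
        return "membership"
    if not channel.is_private:
        return "keyword search"  # reaches public channels Claude isn't in
    return None  # private channels are never searched


def must_be_phi_free(channel: Channel) -> bool:
    return exposure(channel) is not None


inventory = [
    Channel("eng-builds", is_private=False, claude_is_member=True),
    Channel("general", is_private=False, claude_is_member=False),
    Channel("ops-private", is_private=True, claude_is_member=True),
    Channel("care-team", is_private=True, claude_is_member=False),
]
print([c.name for c in inventory if must_be_phi_free(c)])
# ['eng-builds', 'general', 'ops-private']
```

A `None` result means only that Claude can't reach the channel today. An invitation from someone in that private channel changes the result.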

For how Claude's work in each thread is isolated, how connection credentials are held, and where network traffic can go, see [Security and data handling](/docs/claude-tag/concepts/security-and-data).

## Plan and organization requirements

Limiting Claude to approved channels requires an [Enterprise plan](https://claude.com/pricing), in addition to the [general prerequisites for Claude Tag](/docs/claude-tag/admins/setup-overview). The Enterprise plan includes the [setting that turns Claude on or off for an individual channel](/docs/claude-tag/admins/workspaces#turn-claude-tag-on-or-off-and-set-the-version-for-a-scope).

Claude Tag [isn't available in a Claude organization](/docs/claude-tag/concepts/security-and-data) that has any of these:

* Zero Data Retention (ZDR)
* Customer-managed encryption keys
* The HIPAA configuration applied to Claude Code (local mode) and Cowork (local mode)

If your organization has any of these policies, ask your account team about creating a separate Claude organization without them and connecting your Slack workspace to that organization instead.
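
The requirements in this section can be written as a short pre-rollout check. This sketch assumes you record your plan and policies by hand; the policy keys and the function name are hypothetical labels, and the general prerequisites are not modeled.

```python
# Hypothetical keys for the policies that make Claude Tag unavailable.
BLOCKING_POLICIES = {
    "zdr": "Zero Data Retention",
    "cmek": "Customer-managed encryption keys",
    "hipaa_local": "HIPAA configuration for Claude Code and Cowork (local mode)",
}


def rollout_blockers(plan: str, policies: set[str]) -> list[str]:
    """List what stands in the way of a channel-limited Claude Tag rollout."""
    blockers = [
        f"separate organization needed: {label}"
        for key, label in BLOCKING_POLICIES.items()
        if key in policies
    ]
    # The per-channel on/off setting comes with the Enterprise plan.
    if plan != "enterprise":
        blockers.append("Enterprise plan needed")
    return blockers


print(rollout_blockers("enterprise", {"zdr"}))
# ['separate organization needed: Zero Data Retention']
```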

## Limit Claude to PHI-free channels

An Owner turns Claude off everywhere by default, resets workspaces and channels that have their own setting, turns Claude on only in channels approved as PHI-free, turns off direct messages, and blocks channel names that signal PHI. Every setting in these steps is at [`claude.ai/admin-settings/claude-tag`](https://claude.ai/admin-settings/claude-tag), and the workspace and channel settings are on the **Channels** tab under **Claude's access**.

**1. Turn Claude off by default**

Go to [**Claude's access > Channels > Slack**](https://claude.ai/admin-settings/claude-tag/channels/slack) and turn off the **Respond in all channels** switch at the top of the **General** tab. [Limit Claude Tag to specific channels](/docs/claude-tag/admins/restrict-access#limit-claude-tag-to-specific-channels) has the full procedure.

**2. Reset workspaces and channels that have their own setting**

A workspace's or channel's own **Enable Claude Tag** setting takes precedence over the **Slack** page, so Claude stays active in any workspace or channel that was switched on during an earlier pilot. On the **Channels** tab, open the page of each workspace and channel that has its own setting, and click the **Use inherited setting** link under its switch.

**3. Turn Claude on in each approved channel**

On the **Channels** tab, open the approved channel's page and turn on its **Enable Claude Tag in this channel** switch. If the channel isn't listed on the **Channels** tab, [set it up](/docs/claude-tag/admins/attach-to-scope#attach-to-a-channel) first.

**4. Turn off direct messages**

On the same [`claude.ai/admin-settings/claude-tag`](https://claude.ai/admin-settings/claude-tag) page, select **Edit** on the **Direct messages** row and turn off the [**Allow direct messages** toggle](/docs/claude-tag/admins/restrict-access#allow-or-disable-direct-messages). Claude is then reachable only in channels.

**5. Block channel names that signal PHI**

Go to [**Claude's access > Channels > Slack**](https://claude.ai/admin-settings/claude-tag/channels/slack), open the **Advanced** tab, and under **Channels** add the naming patterns your workspace uses for clinical or patient channels to **Blocked channel patterns**, for example `*-patient-*`. Claude won't read or respond in a matching channel even if someone invites it, except in [some Enterprise Grid setups](/docs/claude-tag/admins/restrict-access#blocked-patterns-on-an-enterprise-grid). See [Block or auto-join channels by name](/docs/claude-tag/admins/restrict-access#block-or-auto-join-channels-by-name).
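
Before you save patterns in step 5, it can help to test them against your real channel names. A pattern is written in lowercase, where `*` matches any run of characters and `?` matches exactly one, modeled here with Python's `fnmatch`. The channel names, keyword list, and function name are hypothetical.

```python
from fnmatch import fnmatchcase

# Hypothetical words that suggest a clinical or patient channel.
CLINICAL_HINTS = ("patient", "clinical")


def missed_channels(names: list[str], patterns: list[str]) -> list[str]:
    """Return names that look clinical but match none of the patterns."""
    return [
        name
        for name in names
        if any(hint in name for hint in CLINICAL_HINTS)
        # In blocked patterns, * matches any run of characters and ? exactly one.
        and not any(fnmatchcase(name, pattern) for pattern in patterns)
    ]


names = ["er-patient-handoff", "patient-intake", "clinical-ops", "eng-builds"]
print(missed_channels(names, ["*-patient-*"]))
# ['patient-intake', 'clinical-ops']
print(missed_channels(names, ["*patient*", "*clinical*"]))
# []
```

Under these rules, `*-patient-*` needs a hyphen on both sides of the word, so a name that starts or ends with `patient` needs a broader or additional pattern.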

Any member of the workspace can still invite `@Claude` to a channel that isn't approved. Claude stays silent there, and an @-mention gets a notice that Claude is disabled in that channel instead of a reply.
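
The way these switches combine can be sketched as a lookup from the most specific setting to the most general one. `None` stands for **Use inherited setting**. The function names are hypothetical, the order of a channel's setting ahead of its workspace's setting is an assumption, and blocked channel patterns are not modeled.

```python
from typing import Optional


def claude_enabled(
    slack_default: bool,
    workspace: Optional[bool] = None,
    channel: Optional[bool] = None,
) -> bool:
    """Resolve whether Claude is on in a channel; None means inherited."""
    # Assumption: a channel's own setting wins over its workspace's setting.
    for own_setting in (channel, workspace):
        if own_setting is not None:
            return own_setting
    return slack_default  # the "Respond in all channels" switch


def mention_outcome(enabled: bool) -> str:
    """What an @-mention gets in a channel Claude was invited to."""
    return "reply" if enabled else "disabled notice"


# Slack page off, but a workspace is still on from an earlier pilot.
print(mention_outcome(claude_enabled(False, workspace=True)))  # reply
# After the workspace is reset to inherit (step 2).
print(mention_outcome(claude_enabled(False)))  # disabled notice
# An approved channel switched on (step 3).
print(mention_outcome(claude_enabled(False, channel=True)))  # reply
```

The first case shows why step 1 isn't enough without step 2: a leftover workspace setting keeps Claude on in channels nobody approved.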

Only an Owner of your Claude organization or a [Claude Tag admin](/docs/claude-tag/admins/restrict-access#delegate-claude-tag-administration) can change the **Respond in all channels** switch or an **Enable Claude Tag** switch, and only an Owner can change the **Allow direct messages** toggle. Give the **Claude Tag Admin** permission only to people you trust to approve a channel as PHI-free.
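
For an access review, these permissions can be expressed as a small table and checked against your staff list. In this sketch the role labels, people, and function name are hypothetical; the mapping of settings to roles follows the paragraph above.

```python
# Hypothetical role labels mapped from the permissions described above.
CAN_CHANGE = {
    "Respond in all channels": {"owner", "claude_tag_admin"},
    "Enable Claude Tag": {"owner", "claude_tag_admin"},
    "Allow direct messages": {"owner"},
}


def who_can_change(setting: str, roles: dict[str, str]) -> list[str]:
    """Return, sorted, the people whose role lets them change the setting."""
    return sorted(name for name, role in roles.items() if role in CAN_CHANGE[setting])


staff = {"ana": "owner", "ben": "claude_tag_admin", "chris": "member"}
# Everyone listed here can turn Claude on in a channel.
print(who_can_change("Enable Claude Tag", staff))  # ['ana', 'ben']
print(who_can_change("Allow direct messages", staff))  # ['ana']
```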

## Connect only PHI-free tools

In a channel, Claude signs in to tools outside Slack only through Claude Tag connectors. The first credential you add for a service from the **Claude's connectors** tab becomes active in every workspace and channel as soon as you save it. To narrow its reach, read [where a new connector applies](/docs/claude-tag/admins/add-connections#add-a-connection) before you add a connector.

For a healthcare organization, apply these rules when deciding what to connect:

* Connect only tools that never hold PHI, such as your code host, issue tracker, and internal documentation
* Leave electronic health record systems, clinical systems, and patient communication tools unconnected
* Treat email and calendar as PHI-bearing unless your compliance team has confirmed otherwise, and leave them unconnected until then
* Add connectors inside bundles, and add each bundle to the approved channels that need it, not to the **Slack** page (whose settings apply to every channel in every connected workspace), so a connector never reaches a channel it wasn't reviewed for
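
One way to apply these rules consistently is to review each proposed connector before anyone saves it. The sketch below is illustrative: the `Connector` record, the category names, and the `slack-page` scope label are hypothetical, and it assumes any category not known to be PHI-free needs compliance confirmation.

```python
from dataclasses import dataclass

# Hypothetical category labels for the tool types named in the rules above.
PHI_FREE = {"code_host", "issue_tracker", "internal_docs"}
NEVER_CONNECT = {"ehr", "clinical", "patient_communication"}


@dataclass(frozen=True)
class Connector:
    name: str
    category: str
    scopes: frozenset[str]  # channel names, or "slack-page" for every channel
    in_bundle: bool = True
    confirmed_phi_free: bool = False  # set after compliance review


def review(connector: Connector, approved_channels: set[str]) -> list[str]:
    """Return the rules a proposed connector breaks; empty means none found."""
    findings = []
    if connector.category in NEVER_CONNECT:
        findings.append("leave unconnected")
    elif connector.category not in PHI_FREE and not connector.confirmed_phi_free:
        # Covers email and calendar and, by assumption, any unknown category.
        findings.append("needs compliance confirmation")
    if not connector.in_bundle:
        findings.append("add inside a bundle")
    for scope in sorted(connector.scopes - approved_channels):
        findings.append(f"attached outside approved channels: {scope}")
    return findings


approved = {"eng-builds"}
print(review(Connector("repo", "code_host", frozenset({"eng-builds"})), approved))
# []
print(review(Connector("mail", "email", frozenset({"slack-page"})), approved))
# ['needs compliance confirmation', 'attached outside approved channels: slack-page']
```

The check uses an allowlist of PHI-free categories, so a new kind of tool is flagged by default instead of passing unnoticed.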

Members' own claude.ai connectors, such as their email or calendar, are a separate path to tools outside Slack. In a one-to-one direct message from a member who has connected a Claude account, Claude works on that member's own Claude account and can use those connectors, so keep the **Allow direct messages** toggle off as described in [Limit Claude to PHI-free channels](#limit-claude-to-phi-free-channels).

In channels, Claude can [use a member's own connectors for that member's requests](/docs/claude-tag/concepts/personal-connectors) after the member allows it, and no organization setting turns off personal connectors in channels entirely. These controls apply:

* **Block a connector for everyone.** A connector you restrict for your organization on the [**Connectors** admin page](https://claude.ai/admin-settings/connectors) stays restricted when Claude uses a member's connectors in a channel.
* **Require human review.** On the Enterprise plan, go to [`claude.ai/admin-settings/claude-tag`](https://claude.ai/admin-settings/claude-tag), select the **Personal connectors** tab under **Claude's access**, and turn on **Require human review of every message that uses personal connectors**, so a member reviews every result before it posts to the channel.
* **Treat the rest as PHI-bearing.** Include members' remaining claude.ai connectors in the tools that must stay PHI-free.
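
To find the remaining connectors, subtract the ones you restricted from the ones members use. This sketch assumes you collected the per-member list yourself, for example through a survey; the member names, connector names, and function name are hypothetical.

```python
def remaining_connectors(
    member_connectors: dict[str, set[str]], restricted: set[str]
) -> dict[str, list[str]]:
    """Map each unrestricted personal connector to the members who have it."""
    remaining: dict[str, list[str]] = {}
    for member, connectors in sorted(member_connectors.items()):
        # Organization-restricted connectors stay restricted in channels.
        for connector in connectors - restricted:
            remaining.setdefault(connector, []).append(member)
    return dict(sorted(remaining.items()))


# Hypothetical, manually collected data.
members = {"ana": {"email", "calendar"}, "ben": {"email", "drive"}}
print(remaining_connectors(members, restricted={"email"}))
# {'calendar': ['ana'], 'drive': ['ben']}
```

Each connector in the result is one to either confirm as PHI-free or restrict on the **Connectors** admin page.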

## Train your workspace and monitor approved channels

Settings keep Claude out of unapproved channels and tools. They don't stop a person from typing PHI where Claude can read it. Train everyone in the workspace that patient information never goes in a public channel, in a channel Claude has been added to, or in a tool Claude is connected to. Run your data loss prevention tooling on the approved channels to catch mistakes.
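
As a rough illustration of the kind of pattern check such tooling can run, the sketch below flags messages that contain identifier-like text. The patterns and identifier formats are assumptions, and a few regular expressions miss names and free-text clinical details, so this is not a substitute for dedicated data loss prevention tooling.

```python
import re

# Assumed identifier formats; adapt them to what your organization uses.
PATTERNS = {
    "ssn": re.compile(r"\b\d{3}-\d{2}-\d{4}\b"),
    "mrn": re.compile(r"\bMRN[:#\s]*\d{6,10}\b", re.IGNORECASE),
    "dob": re.compile(r"\bDOB[:\s]*\d{1,2}/\d{1,2}/\d{2,4}\b", re.IGNORECASE),
}


def flag_message(text: str) -> list[str]:
    """Return the labels of the patterns found, without the matched text."""
    return [label for label, pattern in PATTERNS.items() if pattern.search(text)]


print(flag_message("Follow up on MRN: 12345678"))  # ['mrn']
print(flag_message("Deploy moved to 2024-10-01"))  # []
```

Returning labels instead of the matched text keeps the alert from becoming another copy of the PHI.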

## What Claude Tag stores

Anthropic stores two things for the conversations Claude works in: a transcript of each conversation, which includes everything Claude read while working, and the memory notes Claude saves.

Claude keeps separate notes for each channel. From a public channel it can also save workspace notes, and those inform its replies in every channel in the workspace. Notes from a private channel stay in that channel's own store and aren't read anywhere else.
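
The following toy model shows which notes are visible where. It is a sketch of the behavior this page describes, not how Claude Tag stores memory; the class, its methods, and the sample notes are hypothetical.

```python
class MemoryModel:
    """Hypothetical model of note visibility in one workspace."""

    def __init__(self) -> None:
        self.channel_notes: dict[str, list[str]] = {}
        self.workspace_notes: list[str] = []

    def save(self, channel: str, note: str, *, private: bool, workspace: bool = False) -> None:
        if not workspace:
            self.channel_notes.setdefault(channel, []).append(note)
        elif private:
            raise ValueError("notes from a private channel stay in that channel")
        else:
            self.workspace_notes.append(note)

    def visible_in(self, channel: str) -> list[str]:
        # A channel sees its own notes plus every workspace note.
        return self.channel_notes.get(channel, []) + self.workspace_notes

    def remove_scope(self, channel: str) -> None:
        # Deletes the channel's notes; workspace notes are left in place.
        self.channel_notes.pop(channel, None)


memory = MemoryModel()
memory.save("eng-builds", "release checklist", private=False, workspace=True)
memory.save("ops-private", "vendor contact", private=True)
memory.remove_scope("eng-builds")
print(memory.visible_in("ops-private"))  # ['vendor contact', 'release checklist']
print(memory.visible_in("general"))  # ['release checklist']
```

The workspace note outlives the channel it came from, which is why PHI posted in a public channel calls for a check of the workspace's memory too.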

Anyone in a channel can ask Claude what it remembers there and tell it to correct or delete a note. An Owner can view, edit, and delete the memory notes of the workspace or of a channel. Go to [**Claude's access > Channels**](https://claude.ai/admin-settings/claude-tag?access=channels), open the workspace's page (or a channel's page, when that channel has memory of its own), open its **⋯** menu, and select **View memory files**. The **Memory** tab of the [**Activity** page](/docs/claude-tag/admins/audit) opens the same files.

By default, your Slack conversations with Claude aren't used to train Anthropic's models. Anthropic's [model training policy](https://privacy.anthropic.com/en/articles/7996885-how-do-you-use-personal-data-in-model-training) describes when data is used. Claude Tag data is kept until one of the admin actions in [Data lifecycle and deletion](/docs/claude-tag/concepts/data-lifecycle) deletes it. If a retention period for sessions has been set for your organization, see [How long data is kept](/docs/claude-tag/concepts/data-lifecycle#how-long-data-is-kept).

For the full list of what is stored and what each admin action deletes, see [Data lifecycle and deletion](/docs/claude-tag/concepts/data-lifecycle) and [What Claude Tag remembers](/docs/claude-tag/users/memory).

## If PHI is posted where Claude can read it

Anthropic keeps a transcript of each conversation Claude works in, including the messages Claude read. Deleting a message in Slack doesn't remove it from a transcript that already includes it. If PHI is posted in a channel where Claude is turned on, in any public channel of the connected workspace, or in a private channel Claude has been invited to:

1. Report it to your organization's HIPAA privacy officer and follow your incident process.
2. Delete the message in Slack.
3. If the message was posted in a channel where Claude is turned on, have an Owner delete that channel's transcripts and memory immediately by [removing the channel's scope](/docs/claude-tag/concepts/data-lifecycle#delete-data-or-request-deletion). On the **Channels** tab under **Claude's access**, open the channel's page and choose **Remove this scope** from its **⋯** menu, if the menu lists it.
4. If that channel is public, have an Owner also check the workspace's memory, because workspace notes Claude saved from that channel are stored with the workspace and aren't deleted with the channel's scope. On the **Channels** tab, open your workspace's page, choose **View memory files** from its **⋯** menu, and delete any note that contains the information. Deleting a note removes it from what Claude reads in every channel right away.
5. Email [privacy@anthropic.com](mailto:privacy@anthropic.com) to request deletion of the data Claude Tag retained that the admin controls in steps 3 and 4 don't delete, including the workspace's stored memory and any transcript in another channel whose session found the message through search. Include the workspace, the channel, and the time of the message.

Removing a channel's scope also turns Claude off in that channel, because the channel then inherits the off setting from the **Slack** page. To turn Claude back on later, [set the channel up again](/docs/claude-tag/admins/attach-to-scope#attach-to-a-channel) on the **Channels** tab and turn on its **Enable Claude Tag in this channel** switch.
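
Steps 3 and 4 depend on where the message was posted. A minimal sketch of that branching, which could seed an incident runbook, follows. The function and parameter names are hypothetical, it reads step 4 as applying to public channels where Claude is turned on, and your own incident process takes priority.

```python
def response_steps(*, public: bool, claude_on: bool, claude_invited: bool) -> list[int]:
    """Return the numbered steps above that apply to the channel."""
    if not (claude_on or public or claude_invited):
        return []  # outside the cases this section covers
    steps = [1, 2]  # report the incident, delete the Slack message
    if claude_on:
        steps.append(3)  # remove the channel's scope
        if public:
            # Assumption: "that channel" in step 4 is the one from step 3.
            steps.append(4)  # check the workspace's memory
    steps.append(5)  # email privacy@anthropic.com
    return steps


print(response_steps(public=True, claude_on=True, claude_invited=True))
# [1, 2, 3, 4, 5]
print(response_steps(public=True, claude_on=False, claude_invited=False))
# [1, 2, 5]
```

Step 5 applies even when Claude is off in a public channel, because a session in another channel may have found the message through search.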

## Related resources

* [Restrict where Claude Tag operates](/docs/claude-tag/admins/restrict-access): every control that narrows where Claude responds and who can use it
* [Security and data handling](/docs/claude-tag/concepts/security-and-data): sandbox isolation, credential handling, and network egress
* [Data lifecycle and deletion](/docs/claude-tag/concepts/data-lifecycle): what Anthropic stores and how to delete it