# Manage bundles with the API
Source: https://claude.com/docs/claude-tag/admins/manage-bundles-api

Create a Claude Tag bundle from your own systems, add credentials, allow or block domains, and attach the bundle to a Slack channel.

With the Claude Tag API, your own systems can create a [bundle](/docs/claude-tag/concepts/glossary#bundle), add what Claude needs to it, and attach it to a Slack channel. For example, an approval workflow can give a team's channel its tools, and a secrets manager can rotate a credential.

The API is in beta and available to organizations on a Claude Enterprise plan. For channel and workspace settings, see [Manage channels with the API](/docs/claude-tag/admins/manage-channels-api). For a bundle's repositories and plugins, see the [Claude Tag API guide](https://platform.claude.com/docs/en/manage-claude/claude-tag-api).

## Get an API key

Only your organization's primary owner can create the key, in [**Organization settings > API**](https://claude.ai/admin-settings/api-access). Give it the `read:claude_tag` and `write:claude_tag` scopes, and save it in the `ANTHROPIC_API_KEY` environment variable, which the examples on this page read.

> [!WARNING]
>
> A key with the `write:claude_tag` scope can change credentials and network access that people added in claude.ai. Limit who holds one.
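
One way to confirm that the key works is to send a read-only request and look at the status code. This is a minimal sketch: `check_api_key` is a hypothetical helper name, and it assumes that a successful list request returns `200`.

```bash theme={null}
# check_api_key is a hypothetical helper name.
# It lists bundles, discards the body, and prints only the HTTP status code.
check_api_key() {
  curl -sS -o /dev/null -w '%{http_code}\n' \
    "https://api.anthropic.com/v1/organizations/claude_tag/bundles" \
    -H "x-api-key: ${ANTHROPIC_API_KEY:?Set ANTHROPIC_API_KEY first}" \
    -H "anthropic-version: 2026-10-21" \
    -H "anthropic-beta: experimental-claude-tag-2026-10-21"
}

# Usage (assumption: 200 means success):
# check_api_key
```

Because the request is a `GET`, it checks only the `read:claude_tag` scope.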

## Create a bundle

Send the bundle's name as `display_name`. You can also send a `description` and `instructions` for Claude:

```bash theme={null}
curl -X POST \
  "https://api.anthropic.com/v1/organizations/claude_tag/bundles" \
  -H "content-type: application/json" \
  -H "x-api-key: $ANTHROPIC_API_KEY" \
  -H "anthropic-version: 2026-10-21" \
  -H "anthropic-beta: experimental-claude-tag-2026-10-21" \
  -d '{
    "display_name": "Support tools",
    "description": "Billing and status lookups for the support team"
  }'
```

The response holds the bundle's `id`. Save it as `BUNDLE_ID` for the other examples:

```json theme={null}
{
  "type": "bundle",
  "id": "capp_011CZkZjLP1cWxj5EtMmdgbq",
  "display_name": "Support tools",
  "description": "Billing and status lookups for the support team",
  "instructions": null,
  "created_at": "2026-12-20T17:04:11Z",
  "updated_at": "2026-12-20T17:04:11Z"
}
```

The new bundle is empty and isn't attached to any channel or workspace. Two bundles can have the same name, so sending the request twice can create a duplicate. If the request times out or returns a `5xx` error, wait a minute and [list your bundles](#endpoints) before you send it again.
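
A script might create the bundle, print its `id`, and stop on any failure instead of retrying. This sketch assumes that `jq` is installed. The helper name `create_bundle` and the 30-second timeout are illustrative choices.

```bash theme={null}
# create_bundle is a hypothetical helper name. It prints the new bundle's id.
create_bundle() {
  local body response
  # jq escapes quotes and other special characters in the name.
  body=$(jq -n --arg name "$1" '{display_name: $name}') || return 1

  # --fail makes curl exit with an error on HTTP 400 and above.
  # The 30-second limit is an assumption; adjust it for your setup.
  if ! response=$(curl -sS --fail --max-time 30 -X POST \
    "https://api.anthropic.com/v1/organizations/claude_tag/bundles" \
    -H "content-type: application/json" \
    -H "x-api-key: $ANTHROPIC_API_KEY" \
    -H "anthropic-version: 2026-10-21" \
    -H "anthropic-beta: experimental-claude-tag-2026-10-21" \
    -d "$body"); then
    echo "Request failed. After a timeout or 5xx, wait a minute and list your bundles before you retry." >&2
    return 1
  fi

  printf '%s\n' "$response" | jq -r '.id'
}

# Usage:
# BUNDLE_ID=$(create_bundle "Support tools")
```

The sketch leaves out curl's `--retry` option on purpose, because an automatic retry after a timeout could create a second bundle.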

### Rename a bundle

Send the new name to the bundle's URL. You can change `description` and `instructions` the same way, and fields that you leave out keep their values:

```bash theme={null}
curl -X POST \
  "https://api.anthropic.com/v1/organizations/claude_tag/bundles/$BUNDLE_ID" \
  -H "content-type: application/json" \
  -H "x-api-key: $ANTHROPIC_API_KEY" \
  -H "anthropic-version: 2026-10-21" \
  -H "anthropic-beta: experimental-claude-tag-2026-10-21" \
  -d '{"display_name": "Support and billing tools"}'
```

## Add a credential

A credential lets Claude call a service without seeing the secret. [Agent Proxy](/docs/claude-tag/concepts/agent-identity#agent-proxy) adds the secret to Claude's requests to the hosts that you list in `allowed_hosts`. This example reads the service's API key from the `BILLING_API_KEY` environment variable:

```bash theme={null}
curl -X POST \
  "https://api.anthropic.com/v1/organizations/claude_tag/bundles/$BUNDLE_ID/credentials" \
  -H "content-type: application/json" \
  -H "x-api-key: $ANTHROPIC_API_KEY" \
  -H "anthropic-version: 2026-10-21" \
  -H "anthropic-beta: experimental-claude-tag-2026-10-21" \
  -d @- <<EOF
{
  "display_name": "Billing API",
  "allowed_hosts": ["billing.example.com"],
  "auth": {
    "type": "bearer",
    "headers": [
      {"name": "Authorization", "value": "Bearer $BILLING_API_KEY"}
    ]
  }
}
EOF
```

The response holds the credential's `id`, which you need to change the credential later. It never holds the secret. To limit the credential to some paths, also send `path_prefixes`, such as `["/v1/invoices/"]`.
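
A path-limited credential might look like the following sketch. It assumes that `path_prefixes` sits at the top level of the body, next to `allowed_hosts`, and that `jq` is installed. `add_billing_credential` is a hypothetical helper name.

```bash theme={null}
# add_billing_credential is a hypothetical helper name.
add_billing_credential() {
  # Stop if the secret is missing, and export it so that jq can read it.
  export BILLING_API_KEY="${BILLING_API_KEY:?Set BILLING_API_KEY first}"

  # Assumption: path_prefixes is a top-level field, next to allowed_hosts.
  jq -n '{
    display_name: "Billing API",
    allowed_hosts: ["billing.example.com"],
    path_prefixes: ["/v1/invoices/"],
    auth: {
      type: "bearer",
      headers: [
        {name: "Authorization", value: ("Bearer " + env.BILLING_API_KEY)}
      ]
    }
  }' | curl -sS -X POST \
    "https://api.anthropic.com/v1/organizations/claude_tag/bundles/$BUNDLE_ID/credentials" \
    -H "content-type: application/json" \
    -H "x-api-key: $ANTHROPIC_API_KEY" \
    -H "anthropic-version: 2026-10-21" \
    -H "anthropic-beta: experimental-claude-tag-2026-10-21" \
    -d @-
}

# Usage:
# CREDENTIAL_ID=$(add_billing_credential | jq -r '.id')
```

Building the body with `jq` keeps the JSON valid even if the secret contains a quote or a backslash.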

> [!WARNING]
>
> Anyone who can work with Claude where the bundle applies can have Claude use the credential. Give the secret only the access that Claude needs.

### Credential types

Set `auth.type` to one of these types, and put that type's fields next to `type` in `auth`:

| Type | Use it for | Fields |
| :- | :- | :- |
| `bearer` | An API key or token in an HTTP header | `headers`, a list of objects with a `name` and a `value` |
| `basic` | A username and password | `username`, `password` |
| `gcp_service_account_key` | A Google Cloud service account | `key` (the JSON key file's text), `scope`, and optionally `subject` |
| `oauth2_jwt_bearer` | A private key for the OAuth 2.0 JWT bearer flow | `private_key`, `token_endpoint`, `issuer`, `audience`, and optionally `subject`, `scope`, and `jwt_lifetime_seconds` |

Send `key` and `private_key` as JSON strings. In a request like the one above, `"key": $(jq -Rs . key.json)` converts the file's text to an escaped JSON string.
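
For example, a Google Cloud credential might look like this sketch. The display name, the Cloud Storage host, the read-only scope, and the helper name `add_gcp_credential` are illustrative, and the sketch assumes that `scope` is a single string.

```bash theme={null}
# add_gcp_credential is a hypothetical helper name.
# Its first argument is the path to the service account's JSON key file.
# Assumption: scope is a single string. The host and scope are examples.
add_gcp_credential() {
  # jq -Rs reads the whole file as raw text and prints it as one JSON string.
  curl -sS -X POST \
    "https://api.anthropic.com/v1/organizations/claude_tag/bundles/$BUNDLE_ID/credentials" \
    -H "content-type: application/json" \
    -H "x-api-key: $ANTHROPIC_API_KEY" \
    -H "anthropic-version: 2026-10-21" \
    -H "anthropic-beta: experimental-claude-tag-2026-10-21" \
    -d @- <<EOF
{
  "display_name": "Cloud Storage reports",
  "allowed_hosts": ["storage.googleapis.com"],
  "auth": {
    "type": "gcp_service_account_key",
    "key": $(jq -Rs . "$1"),
    "scope": "https://www.googleapis.com/auth/devstorage.read_only"
  }
}
EOF
}

# Usage:
# add_gcp_credential key.json
```

`jq` prints the surrounding quotes itself, so `$(jq -Rs . "$1")` needs none around it.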

Other types, such as OAuth sign-ins, are read-only in the API. You can list them, but you [add, change, and delete them in claude.ai](/docs/claude-tag/admins/add-connections#create-a-bundle).

### Rotate a secret

Before you rotate a secret, read the credential and check its hosts and settings, because someone might have changed them. Then save the credential's `id` as `CREDENTIAL_ID` and send the new secret to the credential's URL. For a `bearer` credential, send every header that it needs, because the new list replaces the old one:

```bash theme={null}
curl -X POST \
  "https://api.anthropic.com/v1/organizations/claude_tag/bundles/$BUNDLE_ID/credentials/$CREDENTIAL_ID" \
  -H "content-type: application/json" \
  -H "x-api-key: $ANTHROPIC_API_KEY" \
  -H "anthropic-version: 2026-10-21" \
  -H "anthropic-beta: experimental-claude-tag-2026-10-21" \
  -d @- <<EOF
{
  "auth": {
    "type": "bearer",
    "headers": [
      {"name": "Authorization", "value": "Bearer $NEW_BILLING_API_KEY"}
    ]
  }
}
EOF
```

Claude starts using the new secret within about a minute. Wait a few minutes before you revoke the old one at the service.
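
An automated rotation could script the host check. This sketch assumes that reading a credential returns its hosts in `allowed_hosts`, the same field that you send to create it, and that `jq` is installed. `check_credential_hosts` is a hypothetical helper name.

```bash theme={null}
# check_credential_hosts is a hypothetical helper name.
# Its first argument is the expected hosts, sorted and comma-separated.
# It returns 0 only if the credential's hosts match exactly.
check_credential_hosts() {
  local response actual
  response=$(curl -sS --fail \
    "https://api.anthropic.com/v1/organizations/claude_tag/bundles/$BUNDLE_ID/credentials/$CREDENTIAL_ID" \
    -H "x-api-key: $ANTHROPIC_API_KEY" \
    -H "anthropic-version: 2026-10-21" \
    -H "anthropic-beta: experimental-claude-tag-2026-10-21") || return 1

  # Assumption: the response lists the hosts in allowed_hosts.
  actual=$(printf '%s\n' "$response" | jq -r '.allowed_hosts | sort | join(",")') || return 1

  if [ "$actual" != "$1" ]; then
    echo "Hosts changed: expected '$1', found '$actual'" >&2
    return 1
  fi
}

# Usage: send the new secret only if this succeeds.
# check_credential_hosts "billing.example.com" && echo "Hosts match"
```

The sketch compares only the hosts, so check other settings, such as `path_prefixes`, separately.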

## Allow or block a domain

A domain entry lets Claude reach a service that needs no credential, or blocks requests to a host. This example allows a status page:

```bash theme={null}
curl -X POST \
  "https://api.anthropic.com/v1/organizations/claude_tag/bundles/$BUNDLE_ID/domains" \
  -H "content-type: application/json" \
  -H "x-api-key: $ANTHROPIC_API_KEY" \
  -H "anthropic-version: 2026-10-21" \
  -H "anthropic-beta: experimental-claude-tag-2026-10-21" \
  -d '{
    "match": {"hosts": ["status.example.com"]},
    "action": {"type": "allow"}
  }'
```

To block the host instead, set `action.type` to `block`. These fields in `match` narrow or widen an entry:

| Field | What it lists | Default for allow | Default for block |
| :- | :- | :- | :- |
| `hosts` | Hosts, such as `example.com`, or `*.example.com` for its subdomains | Required | Required |
| `methods` | HTTP methods | `GET`, `HEAD`, `OPTIONS` | Every method |
| `ports` | Port numbers | `443` | Every port |
| `path_patterns` | Regular expressions for the path, such as `^/docs/` | Every path | Every path |
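
For example, a narrowed block entry might look like this sketch. It assumes that each `match` field takes a JSON list, as `hosts` does. The host, methods, path, and helper name `block_admin_writes` are illustrative.

```bash theme={null}
# block_admin_writes is a hypothetical helper name.
# Assumption: methods and path_patterns take JSON lists, like hosts.
# ports is left out, so the block entry covers every port.
block_admin_writes() {
  curl -sS -X POST \
    "https://api.anthropic.com/v1/organizations/claude_tag/bundles/$BUNDLE_ID/domains" \
    -H "content-type: application/json" \
    -H "x-api-key: $ANTHROPIC_API_KEY" \
    -H "anthropic-version: 2026-10-21" \
    -H "anthropic-beta: experimental-claude-tag-2026-10-21" \
    -d '{
      "match": {
        "hosts": ["*.example.com"],
        "methods": ["POST", "PUT", "PATCH", "DELETE"],
        "path_patterns": ["^/admin/"]
      },
      "action": {"type": "block"}
    }'
}

# Usage:
# block_admin_writes
```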

> [!WARNING]
>
> * **An allow entry can take access away.** If the channel's environment already allows the host, the entry limits Claude to the entry's methods and paths. By default, that stops `POST` requests.
> * **A block entry doesn't cover every request.** Claude's fetch tool and plain HTTP requests follow the [environment's network access](/docs/claude-tag/admins/add-connections#broad-web-access-through-the-environment) instead.
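
If Claude still needs `POST` on a host, an allow entry can list it. This sketch assumes that `methods` is a JSON list that replaces the default list, so it repeats the three default methods. The host and the helper name `allow_with_post` are illustrative.

```bash theme={null}
# allow_with_post is a hypothetical helper name, and the host is an example.
# Assumption: sending methods replaces the default GET, HEAD, and OPTIONS list.
allow_with_post() {
  curl -sS -X POST \
    "https://api.anthropic.com/v1/organizations/claude_tag/bundles/$BUNDLE_ID/domains" \
    -H "content-type: application/json" \
    -H "x-api-key: $ANTHROPIC_API_KEY" \
    -H "anthropic-version: 2026-10-21" \
    -H "anthropic-beta: experimental-claude-tag-2026-10-21" \
    -d '{
      "match": {
        "hosts": ["search.example.com"],
        "methods": ["GET", "HEAD", "OPTIONS", "POST"]
      },
      "action": {"type": "allow"}
    }'
}

# Usage:
# allow_with_post
```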

## Attach the bundle to a channel

Look up the channel's Claude Tag `id` with the workspace and channel IDs that Slack shows:

```bash theme={null}
curl \
  "https://api.anthropic.com/v1/organizations/claude_tag/slack_channels?slack_workspace_id=T01ABCD2EFG&slack_channel_id=C05HJKL6MNP" \
  -H "x-api-key: $ANTHROPIC_API_KEY" \
  -H "anthropic-version: 2026-10-21" \
  -H "anthropic-beta: experimental-claude-tag-2026-10-21"
```

If `data` is empty in the response, [set up the channel](/docs/claude-tag/admins/manage-channels-api#set-up-a-channel) first. Then attach the bundle, and send the `id` from `data` as `slack_channel_id`, not the channel ID that Slack shows:

```bash theme={null}
curl -X POST \
  "https://api.anthropic.com/v1/organizations/claude_tag/bundles/$BUNDLE_ID/targets" \
  -H "content-type: application/json" \
  -H "x-api-key: $ANTHROPIC_API_KEY" \
  -H "anthropic-version: 2026-10-21" \
  -H "anthropic-beta: experimental-claude-tag-2026-10-21" \
  -d '{
    "type": "slack_channel",
    "slack_channel_id": "slch_011CZkZmRt4vNq8sHbYw2KdX"
  }'
```
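
A script could combine the lookup and the attach request. This sketch assumes that `data` is a list whose first item is the matching channel, and that `jq` is installed. `attach_bundle` is a hypothetical helper name.

```bash theme={null}
# attach_bundle is a hypothetical helper name.
# Arguments: the workspace ID and the channel ID that Slack shows.
attach_bundle() {
  local base lookup channel_id
  base="https://api.anthropic.com/v1/organizations/claude_tag"

  # -G sends the --data-urlencode values as query parameters.
  lookup=$(curl -sS --fail -G "$base/slack_channels" \
    --data-urlencode "slack_workspace_id=$1" \
    --data-urlencode "slack_channel_id=$2" \
    -H "x-api-key: $ANTHROPIC_API_KEY" \
    -H "anthropic-version: 2026-10-21" \
    -H "anthropic-beta: experimental-claude-tag-2026-10-21") || return 1

  # Assumption: the first item in data is the matching channel.
  channel_id=$(printf '%s\n' "$lookup" | jq -r '.data[0].id // empty')
  if [ -z "$channel_id" ]; then
    echo "No channel found. Set up the channel first." >&2
    return 1
  fi

  jq -n --arg id "$channel_id" '{type: "slack_channel", slack_channel_id: $id}' |
    curl -sS --fail -X POST "$base/bundles/$BUNDLE_ID/targets" \
      -H "content-type: application/json" \
      -H "x-api-key: $ANTHROPIC_API_KEY" \
      -H "anthropic-version: 2026-10-21" \
      -H "anthropic-beta: experimental-claude-tag-2026-10-21" \
      -d @-
}

# Usage:
# attach_bundle T01ABCD2EFG C05HJKL6MNP
```

Keep the `id` that the attach request returns, because you need it to detach the bundle.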

To check the result, ask `@Claude what can you access from this channel?` in a new thread there.

## Endpoints

Each path starts with `https://api.anthropic.com/v1/organizations/claude_tag`. Lists return 20 items by default. To get the next page, send the response's `next_page` value as the `page` parameter.

| Request | What it does |
| :- | :- |
| `GET /bundles` | Lists your bundles |
| `POST /bundles` | Creates a bundle |
| `GET /bundles/{bundle_id}` | Reads a bundle's name, description, and instructions |
| `POST /bundles/{bundle_id}` | Changes a bundle's name, description, or instructions |
| `GET /bundles/{bundle_id}/credentials` | Lists a bundle's credentials |
| `POST /bundles/{bundle_id}/credentials` | Adds a credential |
| `GET /bundles/{bundle_id}/credentials/{id}` | Reads a credential, without its secret |
| `POST /bundles/{bundle_id}/credentials/{id}` | Updates a credential |
| `DELETE /bundles/{bundle_id}/credentials/{id}` | Deletes a credential and its secret, which you can't undo |
| `GET /bundles/{bundle_id}/domains` | Lists a bundle's domain entries |
| `POST /bundles/{bundle_id}/domains` | Adds a domain entry |
| `GET /bundles/{bundle_id}/domains/{id}` | Reads a domain entry |
| `POST /bundles/{bundle_id}/domains/{id}` | Updates a domain entry |
| `DELETE /bundles/{bundle_id}/domains/{id}` | Deletes a domain entry |
| `GET /bundles/{bundle_id}/targets` | Lists the channels and workspaces that a bundle is attached to |
| `POST /bundles/{bundle_id}/targets` | Attaches a bundle to a channel or workspace |
| `DELETE /bundles/{bundle_id}/targets/{id}` | Detaches a bundle. The `id` is the one that attaching it returned. |

To delete a bundle, use claude.ai.
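
To read every page of a list, a script can follow `next_page` until it runs out. This sketch assumes that list responses put their items in `data`, that `next_page` is `null` or missing on the last page, and that `jq` is installed. `list_all_bundles` is a hypothetical helper name.

```bash theme={null}
# list_all_bundles is a hypothetical helper name.
# It prints one line per bundle: the id, a tab, and the name.
list_all_bundles() {
  local response page
  # The positional parameters hold the page argument. The first request has none.
  set --
  while true; do
    response=$(curl -sS --fail -G \
      "https://api.anthropic.com/v1/organizations/claude_tag/bundles" \
      -H "x-api-key: $ANTHROPIC_API_KEY" \
      -H "anthropic-version: 2026-10-21" \
      -H "anthropic-beta: experimental-claude-tag-2026-10-21" \
      "$@") || return 1

    # Assumption: the items are in data.
    printf '%s\n' "$response" | jq -r '.data[] | "\(.id)\t\(.display_name)"'

    # Assumption: next_page is null or missing on the last page.
    page=$(printf '%s\n' "$response" | jq -r '.next_page // empty')
    [ -n "$page" ] || break
    set -- --data-urlencode "page=$page"
  done
}

# Usage: look for an existing bundle before you retry a create request.
# list_all_bundles | grep -F "Support tools"
```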

## Errors

Some errors have a code in `error.details.error_code`. This table lists the common errors:

| Error | What to do |
| :- | :- |
| `404` with no code | Check the IDs and the `anthropic-beta` header. Without that header, every endpoint returns `404`. |
| `api_key_scope_missing` | Use a key with the scope that the request needs: `read:claude_tag` for `GET`, and `write:claude_tag` for `POST` and `DELETE`. |
| `credential_auth_required` | Send the secret too. An update needs it when it adds a host or changes a setting in `auth`. |
| `credential_host_restricted` | One of your bundles blocks the host. Leave the host out, or check why it's blocked before you change that entry. Some entries can be changed only in claude.ai. |
| `credential_read_only`, `domain_read_only` | Make the change in claude.ai. |
| `bundle_on_call`, `bundle_attachment_not_supported` | Change this bundle in claude.ai. |
| `bundle_limit_exceeded` | Your organization has 400 or more bundles. Delete one in claude.ai. |
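
A script can report both the HTTP status and the code, since not every error has one. This sketch assumes that any `2xx` status means success and that `jq` is installed. `tag_get` is a hypothetical helper name.

```bash theme={null}
# tag_get is a hypothetical helper name. Its first argument is a path, such as /bundles.
tag_get() {
  local response http_status body code
  # -w appends the status code on its own line after the body.
  response=$(curl -sS -w '\n%{http_code}' \
    "https://api.anthropic.com/v1/organizations/claude_tag$1" \
    -H "x-api-key: $ANTHROPIC_API_KEY" \
    -H "anthropic-version: 2026-10-21" \
    -H "anthropic-beta: experimental-claude-tag-2026-10-21") || return 1

  http_status=$(printf '%s\n' "$response" | tail -n 1)
  body=$(printf '%s\n' "$response" | sed '$d')

  case "$http_status" in
    # Assumption: any 2xx status means success.
    2??) printf '%s\n' "$body" ;;
    *)
      # The code stays empty if the error has none or the body isn't JSON.
      code=$(printf '%s\n' "$body" | jq -r '.error.details.error_code? // empty' 2>/dev/null) || code=""
      echo "HTTP $http_status: ${code:-no error code}" >&2
      return 1
      ;;
  esac
}

# Usage:
# tag_get "/bundles/$BUNDLE_ID"
```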

Some organizations, such as ones that use customer-managed encryption keys or store their data outside the US, can't make all of these changes. Ask your Anthropic account team what yours can change.

## Related resources

* [Claude Tag API guide](https://platform.claude.com/docs/en/manage-claude/claude-tag-api): repositories, plugins, rate limits, and Terraform
* [Manage channels with the API](/docs/claude-tag/admins/manage-channels-api): turn Claude on or off in a channel, and change its settings
* [Give Claude access](/docs/claude-tag/admins/add-connections): the same setup in claude.ai
* [Attach bundles to workspaces and channels](/docs/claude-tag/admins/attach-to-scope): how bundles combine