# Manage channels with the API
Source: https://claude.com/docs/claude-tag/admins/manage-channels-api

From your own systems, turn Claude Tag on or off in a Slack channel, set its instructions and model, and check which settings apply.

With the Claude Tag API, your own systems can set up Slack channels for Claude and change their settings. For example, an approval workflow can turn Claude on in each channel that it approves.

The API is in beta and available to organizations on a Claude Enterprise plan. To give a channel tools and credentials, see [Manage bundles with the API](/docs/claude-tag/admins/manage-bundles-api).

## Get an API key

Only your organization's primary owner can create the key, in [**Organization settings > API**](https://claude.ai/admin-settings/api-access). Give it the `read:claude_tag` and `write:claude_tag` scopes, and save it in the `ANTHROPIC_API_KEY` environment variable, which the examples on this page read.

> [!WARNING]
>
> A key with the `write:claude_tag` scope can also change credentials and network access, and delete a channel's data. Limit who holds one.
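
One way to set the variable without leaving the key in your shell history is to read it from a file that only you can open. This is a minimal sketch: the `load_api_key` function and the idea of a key file are hypothetical, and a secrets manager may suit you better.

```bash
# Hypothetical helper: reads the key from the file in $1 and exports it.
# Assumption: the file holds only the key.
load_api_key() {
  key=$(cat "$1") || return 1
  if [ -z "$key" ]; then
    echo "The key file is empty: $1" >&2
    return 1
  fi
  ANTHROPIC_API_KEY="$key"
  export ANTHROPIC_API_KEY
}
```

For example, run `load_api_key ./claude-tag-key.txt`, where the file name is a placeholder for your own.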

## Set up a channel

Send the workspace and channel IDs that Slack uses, with any [settings](#channel-settings) that you want. When you open Slack in a browser, the channel's address holds the workspace ID and then the channel ID, such as `https://app.slack.com/client/T01ABCD2EFG/C05HJKL6MNP`. The workspace ID starts with `T`. If the first ID in the address starts with `E`, open Slack with the workspace's own URL to see the one that starts with `T`.
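
If you script this step, you can split both IDs out of the address. This minimal sketch assumes that the address has the same shape as the example, and the variable names are hypothetical.

```bash
# Assumption: the address looks like .../client/<workspace ID>/<channel ID>.
url="https://app.slack.com/client/T01ABCD2EFG/C05HJKL6MNP"

ids="${url#*/client/}"              # Everything after /client/
WORKSPACE_ID="${ids%%/*}"           # Hypothetical name: the first segment
rest="${ids#*/}"                    # Everything after the first segment
SLACK_CHANNEL_ID="${rest%%[/?]*}"   # Hypothetical name: up to the next / or ?

# Warn when the first ID isn't a workspace ID, such as one that starts with E.
case "$WORKSPACE_ID" in
  T*) echo "$WORKSPACE_ID $SLACK_CHANNEL_ID" ;;
  *) echo "Open Slack with the workspace's own URL to get the T ID." >&2 ;;
esac
```

The setup request sends both IDs: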

```bash
curl -X POST \
  "https://api.anthropic.com/v1/organizations/claude_tag/slack_channels" \
  -H "content-type: application/json" \
  -H "x-api-key: $ANTHROPIC_API_KEY" \
  -H "anthropic-version: 2026-10-21" \
  -H "anthropic-beta: experimental-claude-tag-2026-10-21" \
  -d '{
    "slack": {
      "workspace_id": "T01ABCD2EFG",
      "channel_id": "C05HJKL6MNP"
    },
    "settings": {
      "enabled": true,
      "instructions": "Answer in the language of the question."
    }
  }'
```

The response holds the channel's `id`, which starts with `slch_`. Save it as `CHANNEL_ID` for the other examples. If the channel is already set up, the request applies your settings and returns the same channel, so it's safe to repeat.
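
A minimal sketch of saving the `id`, assuming that `jq` is installed and that `id` is at the top level of the response. The `read_channel_id` function is hypothetical.

```bash
# Hypothetical helper: reads a response on stdin and prints the channel's id.
# Assumption: id is a top-level field of the response.
read_channel_id() {
  # select drops anything that isn't a slch_ string, and -e then exits nonzero.
  jq -er '.id | select(type == "string" and startswith("slch_"))'
}
```

For example, add `-o response.json` to the request, and then run `CHANNEL_ID=$(read_channel_id < response.json)`. An error response has no matching `id`, so the command fails instead of saving a wrong value.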

This request doesn't add Claude to the channel in Slack, so someone in the channel still needs to do that. For a private channel, add Claude in Slack before you send the request.

### Turn Claude on only in approved channels

To keep Claude off everywhere except the channels that you approve, start in claude.ai:

1. An Owner opens the [**Slack** page](https://claude.ai/admin-settings/claude-tag/channels/slack) in Claude Tag settings and turns off the switch at the top of the **General** tab. Don't use the switch at the top of Claude Tag settings, which is a different control that turns Claude off in approved channels too.
2. The Owner [resets each workspace and channel that has its own setting](/docs/claude-tag/admins/restrict-access#limit-claude-tag-to-specific-channels), because those stay on.
3. Your approval system sets up each approved channel with `enabled` set to `true`.

One-to-one DMs, channels with guests, and shared channels need more than these steps. See [Limit Claude Tag to specific channels](/docs/claude-tag/admins/restrict-access#limit-claude-tag-to-specific-channels) for each.
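
Step 3 could look like this minimal sketch. It assumes that your approval system writes a text file with one workspace ID and channel ID pair per line. The file format and the `enable_approved_channels` function are hypothetical.

```bash
# Hypothetical helper: turns Claude on in each channel listed in the file in $1.
# Assumption: each line holds a workspace ID and a channel ID, split by a space.
enable_approved_channels() {
  # The second test keeps a last line that has no trailing newline.
  while read -r workspace_id channel_id || [ -n "$workspace_id" ]; do
    [ -n "$channel_id" ] || continue   # Skip blank or incomplete lines
    curl -sS -X POST \
      "https://api.anthropic.com/v1/organizations/claude_tag/slack_channels" \
      -H "content-type: application/json" \
      -H "x-api-key: $ANTHROPIC_API_KEY" \
      -H "anthropic-version: 2026-10-21" \
      -H "anthropic-beta: experimental-claude-tag-2026-10-21" \
      -d "{\"slack\": {\"workspace_id\": \"$workspace_id\", \"channel_id\": \"$channel_id\"}, \"settings\": {\"enabled\": true}}"
    echo   # Put each response on its own line
  done < "$1"
}
```

Because the setup request is safe to repeat, you can rerun this on the whole file. It only turns Claude on, so deleting a line from the file doesn't turn Claude off in that channel.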

## Change a channel's settings

Send only the settings that you want to change. This example turns Claude off in the channel:

```bash
curl -X POST \
  "https://api.anthropic.com/v1/organizations/claude_tag/slack_channels/$CHANNEL_ID" \
  -H "content-type: application/json" \
  -H "x-api-key: $ANTHROPIC_API_KEY" \
  -H "anthropic-version: 2026-10-21" \
  -H "anthropic-beta: experimental-claude-tag-2026-10-21" \
  -d '{"settings": {"enabled": false}}'
```

In a channel shared across Enterprise Grid workspaces, [use other controls](/docs/claude-tag/admins/restrict-access#limit-claude-in-a-channel-shared-across-workspaces) to keep Claude out.

### Channel settings

You can send these in `settings`:

| Setting | What it controls |
| :- | :- |
| `enabled` | Whether Claude is on: `true` or `false` |
| `instructions` | Guidance that Claude reads in every session, up to 8,192 characters |
| `model` | The [model](https://platform.claude.com/docs/en/models/overview) that new sessions start on |
| `environment_id` | The [environment](/docs/claude-tag/admins/customize#configure-the-environment-for-a-scope) that sessions run in |
| `guest_policy` | What Claude does [while a Slack guest is in the channel](/docs/claude-tag/admins/restrict-access#restrict-guest-channels), and in channels shared with another company: `{"type": "restrict"}`, `{"type": "channel_only"}`, or `{"type": "allow"}` |
| `reply_mode` | [When Claude replies](/docs/claude-tag/users/when-claude-responds): `{"type": "automatic"}`, `{"type": "mention_only"}`, `{"type": "always_awake"}`, or `{"type": "thread"}` |
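
`guest_policy` and `reply_mode` take an object with a `type`, not a plain string. This minimal sketch sends both in one request. The `limit_channel` function is hypothetical, and the two values are only sample choices from the table.

```bash
# Hypothetical helper: changes two settings on the channel whose id is in $1.
# The values are sample choices; pick the ones that fit your channel.
limit_channel() {
  curl -sS -X POST \
    "https://api.anthropic.com/v1/organizations/claude_tag/slack_channels/$1" \
    -H "content-type: application/json" \
    -H "x-api-key: $ANTHROPIC_API_KEY" \
    -H "anthropic-version: 2026-10-21" \
    -H "anthropic-beta: experimental-claude-tag-2026-10-21" \
    -d '{"settings": {"guest_policy": {"type": "restrict"}, "reply_mode": {"type": "mention_only"}}}'
}
```

For example, run `limit_channel "$CHANNEL_ID"`.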

To go back to the value from the workspace or the **Slack** page, send `null` for that setting. You can't clear `reply_mode` this way, so send `{"type": "automatic"}` instead. Some values aren't available in every channel or organization.
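
A minimal sketch of that rule, which sends `null` for most settings and handles `reply_mode` separately. The `reset_setting` function is hypothetical.

```bash
# Hypothetical helper: resets the setting named in $2 on the channel in $1.
reset_setting() {
  case "$2" in
    reply_mode) value='{"type": "automatic"}' ;;   # Can't be cleared with null
    *) value='null' ;;                             # Falls back to the inherited value
  esac
  curl -sS -X POST \
    "https://api.anthropic.com/v1/organizations/claude_tag/slack_channels/$1" \
    -H "content-type: application/json" \
    -H "x-api-key: $ANTHROPIC_API_KEY" \
    -H "anthropic-version: 2026-10-21" \
    -H "anthropic-beta: experimental-claude-tag-2026-10-21" \
    -d "{\"settings\": {\"$2\": $value}}"
}
```

For example, `reset_setting "$CHANNEL_ID" model` sends `{"settings": {"model": null}}`.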

## Check which settings apply

A channel also inherits settings from its workspace and from the **Slack** page. To see the combined values, add `include_inherited=true` when you read the channel:

```bash
curl \
  "https://api.anthropic.com/v1/organizations/claude_tag/slack_channels/$CHANNEL_ID?include_inherited=true" \
  -H "x-api-key: $ANTHROPIC_API_KEY" \
  -H "anthropic-version: 2026-10-21" \
  -H "anthropic-beta: experimental-claude-tag-2026-10-21"
```

In the response, `settings` holds the values that apply, and `sources` shows where each one comes from.
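
To compare the two fields without the rest of the response, you could filter it. This minimal sketch assumes that `jq` is installed and that both fields are at the top level of the response. The `show_settings` function is hypothetical.

```bash
# Hypothetical helper: prints only settings and sources for the channel in $1.
# Assumption: both are top-level fields of the response.
show_settings() {
  curl -sS \
    "https://api.anthropic.com/v1/organizations/claude_tag/slack_channels/$1?include_inherited=true" \
    -H "x-api-key: $ANTHROPIC_API_KEY" \
    -H "anthropic-version: 2026-10-21" \
    -H "anthropic-beta: experimental-claude-tag-2026-10-21" |
    jq '{settings, sources}'
}
```

For example, run `show_settings "$CHANNEL_ID"` after a change to confirm that the value you expect applies.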

## Find a channel's ID

If you didn't save a channel's `id`, look it up with the IDs that Slack uses:

```bash
curl \
  "https://api.anthropic.com/v1/organizations/claude_tag/slack_channels?slack_workspace_id=T01ABCD2EFG&slack_channel_id=C05HJKL6MNP" \
  -H "x-api-key: $ANTHROPIC_API_KEY" \
  -H "anthropic-version: 2026-10-21" \
  -H "anthropic-beta: experimental-claude-tag-2026-10-21"
```

The response returns the channel in `data`, which is empty if the channel isn't set up. To list every channel that's set up in the workspace, leave out `slack_channel_id`.
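
A script needs to handle the empty case. This minimal sketch assumes that `jq` is installed and that `data` is an array of channels that each have an `id`. The `find_channel_id` function is hypothetical.

```bash
# Hypothetical helper: prints the id for workspace $1 and Slack channel $2.
# Assumption: data is an array, and each item has an id field.
find_channel_id() {
  curl -sS \
    "https://api.anthropic.com/v1/organizations/claude_tag/slack_channels?slack_workspace_id=$1&slack_channel_id=$2" \
    -H "x-api-key: $ANTHROPIC_API_KEY" \
    -H "anthropic-version: 2026-10-21" \
    -H "anthropic-beta: experimental-claude-tag-2026-10-21" |
    jq -er '.data[0].id // empty'   # -e exits nonzero when nothing is printed
}
```

For example, `CHANNEL_ID=$(find_channel_id T01ABCD2EFG C05HJKL6MNP)` fails when it finds no channel, so your script can stop or set the channel up.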

## Remove a channel

To keep Claude out of a channel, set `enabled` to `false` instead of removing it. A removed channel goes back to the workspace's settings, which can turn Claude on again.

> [!WARNING]
>
> Removing a channel can't be undone. It deletes the channel's settings, bundle attachments, sessions, transcripts, memory, routines, and artifacts in Claude Tag. It doesn't change the channel in Slack.

Turn Claude off in the channel first, or the request fails with `slack_channel_enabled`. Then remove the channel:

```bash
curl -X DELETE \
  "https://api.anthropic.com/v1/organizations/claude_tag/slack_channels/$CHANNEL_ID" \
  -H "x-api-key: $ANTHROPIC_API_KEY" \
  -H "anthropic-version: 2026-10-21" \
  -H "anthropic-beta: experimental-claude-tag-2026-10-21"
```
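
To run both requests in order, a minimal sketch could send the `DELETE` only after the first request succeeds. The `remove_channel` function is hypothetical.

```bash
# Hypothetical helper: turns Claude off in the channel in $1, then removes it.
remove_channel() {
  url="https://api.anthropic.com/v1/organizations/claude_tag/slack_channels/$1"

  # -f makes curl exit nonzero on an HTTP error, which skips the DELETE.
  curl -fsS -X POST "$url" -o /dev/null \
    -H "content-type: application/json" \
    -H "x-api-key: $ANTHROPIC_API_KEY" \
    -H "anthropic-version: 2026-10-21" \
    -H "anthropic-beta: experimental-claude-tag-2026-10-21" \
    -d '{"settings": {"enabled": false}}' || return 1

  # This request can't be undone.
  curl -fsS -X DELETE "$url" \
    -H "x-api-key: $ANTHROPIC_API_KEY" \
    -H "anthropic-version: 2026-10-21" \
    -H "anthropic-beta: experimental-claude-tag-2026-10-21"
}
```

With `-f`, curl doesn't print the body of an error response, so repeat a failed request without it to read the error code.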

## Endpoints

Each path starts with `https://api.anthropic.com/v1/organizations/claude_tag`. Lists return 20 items per page by default. To get the next page, send the response's `next_page` value as the `page` parameter, and repeat until `next_page` is `null`.

| Request | What it does |
| :- | :- |
| `GET /slack_channels` | Lists a workspace's channels, or finds one |
| `POST /slack_channels` | Sets up a channel |
| `GET /slack_channels/{id}` | Reads a channel's settings |
| `POST /slack_channels/{id}` | Changes a channel's settings |
| `DELETE /slack_channels/{id}` | Removes a channel, which you can't undo |
| `GET /slack_workspaces` | Lists your workspaces |
| `GET /slack_workspaces/{id}` | Reads a workspace's settings |
| `POST /slack_workspaces/{id}` | Changes a workspace's settings, which its channels inherit |
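
A minimal sketch of paging through `GET /slack_channels`. It assumes that `jq` is installed and that `data` is an array of channels that each have an `id`. The `list_channel_ids` function is hypothetical.

```bash
# Hypothetical helper: prints the id of every channel set up in workspace $1.
# Assumption: data is an array, and each item has an id field.
list_channel_ids() {
  workspace_id="$1"
  page=""
  while :; do
    # Build the query parameters; the first request has no page value.
    set -- --data-urlencode "slack_workspace_id=$workspace_id"
    if [ -n "$page" ]; then
      set -- "$@" --data-urlencode "page=$page"
    fi

    # -G sends the parameters in the URL of a GET request.
    response=$(curl -fsS -G \
      "https://api.anthropic.com/v1/organizations/claude_tag/slack_channels" \
      "$@" \
      -H "x-api-key: $ANTHROPIC_API_KEY" \
      -H "anthropic-version: 2026-10-21" \
      -H "anthropic-beta: experimental-claude-tag-2026-10-21") || return 1

    printf '%s\n' "$response" | jq -r '.data[].id'

    # A null next_page becomes an empty string, which ends the loop.
    page=$(printf '%s\n' "$response" | jq -r '.next_page // empty')
    [ -n "$page" ] || break
  done
}
```

For example, run `list_channel_ids T01ABCD2EFG`.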

A workspace takes the same settings as a channel, except `reply_mode`.
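
A minimal sketch of changing a workspace's settings. It assumes that the request body has the same `settings` shape as a channel's, and that `{id}` is the `id` that `GET /slack_workspaces` returns. The `set_workspace_instructions` function and the instruction text are hypothetical.

```bash
# Hypothetical helper: sets sample instructions on the workspace in $1.
# Assumption: the body uses the same settings shape as a channel request.
# Assumption: $1 is an id from GET /slack_workspaces.
set_workspace_instructions() {
  curl -sS -X POST \
    "https://api.anthropic.com/v1/organizations/claude_tag/slack_workspaces/$1" \
    -H "content-type: application/json" \
    -H "x-api-key: $ANTHROPIC_API_KEY" \
    -H "anthropic-version: 2026-10-21" \
    -H "anthropic-beta: experimental-claude-tag-2026-10-21" \
    -d '{"settings": {"instructions": "Keep answers short."}}'
}
```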

## Errors

Some errors have a code in `error.details.error_code`, and this table lists the common ones:

| Error | What to do |
| :- | :- |
| `404` with no code | Check the IDs and the `anthropic-beta` header. When you set up a channel, also check that Claude's Slack app is installed and can see the channel. |
| `api_key_scope_missing` | Use a key with the scope that the request needs: `read:claude_tag` for `GET`, and `write:claude_tag` for `POST` and `DELETE`. |
| A code that starts with `slack_channel_set_up_` | The channel was set up, but your settings weren't saved. Correct them and send the request again. |
| `slack_channel_enabled` | Set `enabled` to `false` before you remove the channel. |
| `compliance_configuration_restricted` | Your organization can't make this change, for example because it uses zero data retention. |
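
A script can branch on these codes. This minimal sketch assumes that `jq` is installed. The `error_advice` and `explain_error` functions and the message wording are hypothetical.

```bash
# Hypothetical helper: prints a next step for the error code in $1.
error_advice() {
  case "$1" in
    api_key_scope_missing) echo "Use a key with the scope that the request needs." ;;
    slack_channel_set_up_*) echo "Correct the settings and send the request again." ;;
    slack_channel_enabled) echo "Set enabled to false, then remove the channel." ;;
    compliance_configuration_restricted) echo "Your organization can't make this change." ;;
    "") echo "No code. For a 404, check the IDs and the anthropic-beta header." ;;
    *) echo "Unlisted code: $1" ;;
  esac
}

# Hypothetical helper: reads an error response on stdin and prints the advice.
explain_error() {
  # A missing code becomes an empty string.
  error_advice "$(jq -r '.error.details.error_code // empty')"
}
```

For example, save a failed response with `-o response.json`, and then run `explain_error < response.json`. The `slack_channel_set_up_*` pattern matches on the prefix, because several codes can start with it.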

## Related resources

* [Claude Tag API guide](https://platform.claude.com/docs/en/manage-claude/claude-tag-api): every setting in detail, rate limits, and Terraform
* [Manage bundles with the API](/docs/claude-tag/admins/manage-bundles-api): give a channel tools, credentials, and network access
* [Customize Claude Tag](/docs/claude-tag/admins/customize): the same settings in claude.ai