# Migrate from the earlier Claude in Slack
Source: https://claude.com/docs/claude-tag/admins/migrate-from-earlier

Claude Tag replaces the earlier per-user Claude in Slack app in place. See what changes, what stays, how to set the version, and what existing users notice.

If your organization already used the earlier Claude in Slack, including [Claude Code in Slack](https://code.claude.com/docs/en/slack), [Claude Tag](https://claude.com/product/tag) replaces it. Your existing Slack app and `@Claude` handle stay, and no data migrates. What changes is who Claude acts as and who sets it up.

> [!NOTE]
>
> If your Team plan organization has the single [**Respond in channels** switch](/docs/claude-tag/admins/workspaces#turn-claude-tag-on-or-off-on-the-team-plan), it has no **Claude Tag version** controls and there is nothing to migrate.

## Switch your workspace to Claude Tag

**1. Connect the workspace in the Claude console**

Open [`claude.ai/admin-settings/claude-tag`](https://claude.ai/admin-settings/claude-tag). If your workspace isn't paired, run [setup](/docs/claude-tag/admins/setup-overview); if it is, you're already on Claude Tag. Once the workspace is paired, channels and linked-user DMs answer with the New version by default, with no per-channel action needed.

**2. Check for channels still on Legacy**

Pairing defaults every workspace and channel to **New**, so this is usually quick.

1. Go to [**Claude's access > Channels**](https://claude.ai/admin-settings/claude-tag?access=channels). A workspace or channel set to Legacy shows **legacy Claude in Slack** in the **Changes from defaults** column.
2. Open each one, and on its **Advanced** tab set **Claude Tag version** to **New**.
3. Check the **Slack** row separately, because it never shows that marker. Go to [**Claude's access > Channels > Slack**](https://claude.ai/admin-settings/claude-tag/channels/slack), open its **Advanced** tab, and if **Claude Tag version** shows **Legacy (disabled)**, set it to **New**.
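
The check above can be sketched as a small model that shows why scanning the **Changes from defaults** column isn't enough. This is an illustration, not a Claude API: the `Scope` type, its fields, and the workspace and channel names are all hypothetical.

```python
from dataclasses import dataclass

NEW = "New"
LEGACY = "Legacy (disabled)"


@dataclass(frozen=True)
class Scope:
    """Hypothetical stand-in for one row on the Channels tab."""
    name: str
    version: str
    is_slack_row: bool = False


def shows_marker(scope: Scope) -> bool:
    # The Slack row never shows "legacy Claude in Slack", even on Legacy.
    return scope.version == LEGACY and not scope.is_slack_row


def needs_switch(scopes: list[Scope]) -> list[str]:
    # Read the version setting itself, so the Slack row is included.
    return [s.name for s in scopes if s.version == LEGACY]


scopes = [  # hypothetical names
    Scope("Slack", LEGACY, is_slack_row=True),
    Scope("acme-workspace", NEW),
    Scope("#support", LEGACY),
]

marked = [s.name for s in scopes if shows_marker(s)]
print(marked)                # ['#support']
print(needs_switch(scopes))  # ['Slack', '#support']
```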

**3. Give Claude its connections**

The New version starts with no access of its own. GitHub repositories and other connections do not carry over from individual users' linked accounts, so code requests in a switched channel have nothing to clone until you configure them. Follow the [setup overview](/docs/claude-tag/admins/setup-overview) to add connections, and [GitHub access](/docs/claude-tag/admins/configure-github) for code work specifically.

If your teams keep custom skills in a repository's `.claude/skills/` folder, those skills apply only in threads that have that repository. Add the repository to a [bundle](/docs/claude-tag/concepts/glossary#access-bundle) that applies to the channel, and have users name the repository in the thread's first message. To give skills to every channel in a workspace, or in all of Slack, add them through a [skills repository](/docs/claude-tag/admins/skills-repo).
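
A minimal sketch of the two ways a skill can reach a thread, assuming a repository's skills need both conditions: the repository is in a bundle that applies to the channel, and it's named in the first message. The function, its parameters, and the repository and skill names are hypothetical.

```python
def skills_in_thread(
    shared_skills: set[str],
    repo_skills: dict[str, set[str]],
    bundle_repos: set[str],
    named_repos: set[str],
) -> set[str]:
    """Hypothetical model of which skills apply in one thread."""
    # Skills from a skills repository reach every channel in their scope.
    skills = set(shared_skills)
    # Assumption: a repo must be both in the bundle and named by the user.
    for repo in bundle_repos & named_repos:
        skills |= repo_skills.get(repo, set())
    return skills


shared = {"triage"}                        # hypothetical skill name
per_repo = {"web-app": {"release-notes"}}  # from .claude/skills/
bundle = {"web-app"}

unnamed = skills_in_thread(shared, per_repo, bundle, set())
named = skills_in_thread(shared, per_repo, bundle, {"web-app"})
print(sorted(unnamed))  # ['triage']
print(sorted(named))    # ['release-notes', 'triage']
```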

**4. Tell your users**

Send them [Get started](/docs/claude-tag/users/getting-started). The visible change is that work now belongs to the channel; see [What existing users notice after the switch](#what-existing-users-notice-after-the-switch) below.

**You'll see:** the workspace under **Connected workspaces** on the **Slack** page, **New** as the **Slack** page's **Claude Tag version**, and no row on the **Channels** tab showing **legacy Claude in Slack**.

### If `@Claude` doesn't respond at all

On Enterprise Grid, an earlier install can lose its connection and stop responding in every workspace. To refresh it without uninstalling, follow the reinstall in [Claude is silent everywhere on Enterprise Grid](/docs/claude-tag/admins/troubleshooting#claude-is-silent-everywhere-on-enterprise-grid). Then send `@Claude connect` again in a channel of the workspace you're migrating, and [pair the workspace](/docs/claude-tag/admins/setup-overview#pair-your-slack-workspace) with the new code.

> [!WARNING]
>
> The earlier Claude in Slack app, shown as **Legacy (disabled)** in the **Claude Tag version** setting, is retired.
>
> * **In a workspace paired with your Claude organization**: a mention in a channel that's still set to **Legacy (disabled)** gets [a notice or no reply](/docs/claude-tag/admins/restrict-access#migrate-from-the-earlier-claude-in-slack). To move the channel off **Legacy (disabled)**, open its page under [**Claude's access > Channels**](https://claude.ai/admin-settings/claude-tag?access=channels) and set **Claude Tag version** to **New** on its **Advanced** tab. If the channel inherits the setting, set **Claude Tag version** to **New** on the **Advanced** tab of its workspace's page instead.
> * **In a workspace that no organization has paired**: people who mention or message `@Claude` get a [reply that the workspace isn't set up](/docs/claude-tag/admins/troubleshooting#this-workspace-isn%E2%80%99t-set-up-for-claude-tag-yet) for Claude Tag.
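
The cases in the warning can be sketched as a decision rule, which helps map a symptom back to its fix. The function name and return strings are hypothetical, and the sketch assumes Claude is turned on for the channel and its connection is healthy.

```python
def mention_outcome(paired: bool, channel_version: str) -> str:
    """Hypothetical model of what an @Claude mention in a channel gets.

    Assumes Claude is turned on and connected; `channel_version` is the
    version in effect after any inheritance.
    """
    if not paired:
        return "reply that the workspace isn't set up"
    if channel_version == "Legacy (disabled)":
        return "notice or no reply"
    return "answer from Claude Tag"


print(mention_outcome(False, "New"))               # reply that the workspace isn't set up
print(mention_outcome(True, "Legacy (disabled)"))  # notice or no reply
print(mention_outcome(True, "New"))                # answer from Claude Tag
```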

## What stays the same

* The Slack app and the `@Claude` handle. Your existing Claude in Slack settings (allowed users, verified-domain restriction) carry over. If your earlier install predates a permission Claude now uses, the `@Claude connect` reply says so when you pair. A Slack admin then clicks the install link in that reply and approves the consent screen, which installs over the existing app. If no permission is missing, no app-side action is needed.
* One-to-one direct messages still run on the user's own claude.ai account, as before. The shift to a shared identity applies to channels.
* Users who already linked their claude.ai account keep that connection, which powers their DMs.
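
A minimal sketch of the split between DMs and channels, assuming the workspace is on the New version. The function, the `surface` values, and the user names are hypothetical, and returning `None` for a DM from an unlinked user only marks that there's no linked account to run on.

```python
from typing import Optional

AGENT = "shared agent identity"  # hypothetical label


def acting_identity(
    surface: str, user: str, linked_accounts: dict[str, str]
) -> Optional[str]:
    """Hypothetical model of who Claude acts as on the New version."""
    if surface == "channel":
        # Channels use one identity, whoever asked.
        return AGENT
    if surface == "dm":
        # One-to-one DMs use the sender's linked claude.ai account, if any.
        return linked_accounts.get(user)
    raise ValueError(f"unknown surface: {surface}")


linked = {"ana": "ana's claude.ai account"}  # hypothetical user

print(acting_identity("channel", "ana", linked))  # shared agent identity
print(acting_identity("dm", "ana", linked))       # ana's claude.ai account
```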

## How Claude Tag differs from the earlier app

The earlier app linked each user's own claude.ai account, so it answered as that person and used their connectors. Claude Tag has one identity for the team, provisioned by an admin who also sets what it can reach in each channel.

| Aspect | Legacy (the earlier Claude in Slack) | New (Claude Tag) |
| :- | :- | :- |
| Identity | Each user links their own claude.ai account | One agent identity with org-level service credentials |
| Sessions | Spawned per request | One persistent session per thread, shared with the channel |
| Memory | None | Per-channel memory, plus workspace notes shared from public channels |
| Standing work | None | Routines and channel watching |
| Who sets it up | Each user, individually | An Owner, once |

You control each workspace and channel with an enable switch and a **Claude Tag version** setting on its page. Bundles apply only where the New version answers. See [Turn Claude Tag on or off and set the version for a scope](/docs/claude-tag/admins/workspaces#turn-claude-tag-on-or-off-and-set-the-version-for-a-scope) for both controls and where to set them.
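
The **Sessions** row in the table can be sketched as two lookup rules, which shows why a teammate's reply in a thread reaches the same session under New. The classes, the `(channel, thread)` key, and the sample names are hypothetical, not a description of how Claude Tag stores sessions.

```python
from itertools import count


class PerRequestSessions:
    """Hypothetical Legacy model: every request spawns a new session."""

    def __init__(self) -> None:
        self._ids = count(1)

    def session_for(self, channel: str, thread: str, user: str) -> int:
        return next(self._ids)


class PerThreadSessions:
    """Hypothetical New model: one persistent session per thread."""

    def __init__(self) -> None:
        self._ids = count(1)
        self._by_thread: dict[tuple[str, str], int] = {}

    def session_for(self, channel: str, thread: str, user: str) -> int:
        key = (channel, thread)  # the user is deliberately not in the key
        if key not in self._by_thread:
            self._by_thread[key] = next(self._ids)
        return self._by_thread[key]


requests = [("#eng", "t1", "ana"), ("#eng", "t1", "ben"), ("#eng", "t2", "ana")]

legacy, new = PerRequestSessions(), PerThreadSessions()
legacy_ids = [legacy.session_for(*r) for r in requests]
new_ids = [new.session_for(*r) for r in requests]
print(legacy_ids)  # [1, 2, 3]
print(new_ids)     # [1, 1, 2]
```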

## Two versions of the same Slack app

The earlier Claude in Slack and Claude Tag are two versions of the same `@Claude` Slack app, not two apps, so there is nothing to uninstall. If a workspace or channel is still on Legacy, open its page under [**Claude's access > Channels**](https://claude.ai/admin-settings/claude-tag?access=channels) and set **Claude Tag version** to **New** on its **Advanced** tab. Choosing **Inherit** instead works only when the workspace, or the **Slack** page above it, is set to **New**. A workspace or channel can't be switched to **Legacy (disabled)**. In one that's still on Legacy, channels get [a notice or no reply](/docs/claude-tag/admins/restrict-access#migrate-from-the-earlier-claude-in-slack) instead of answers.
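
A minimal sketch of **Inherit**, assuming the nearest explicit setting wins when going from the channel to its workspace to the **Slack** page, and that the **Slack** page always holds an explicit value. Both rules and the function names are assumptions for illustration.

```python
NEW = "New"
LEGACY = "Legacy (disabled)"
INHERIT = "Inherit"


def effective_version(channel: str, workspace: str, slack: str) -> str:
    """Hypothetical resolver. Assumption: nearest explicit setting wins."""
    for setting in (channel, workspace, slack):
        if setting != INHERIT:
            return setting
    # Assumption: the Slack page is never left without an explicit value.
    raise ValueError("the Slack page needs an explicit version")


def can_switch_to(version: str) -> bool:
    # A workspace or channel can't be switched to Legacy (disabled).
    return version != LEGACY


print(effective_version(INHERIT, INHERIT, NEW))  # New
print(effective_version(INHERIT, LEGACY, NEW))   # Legacy (disabled)
print(can_switch_to(LEGACY))                     # False
```

Under this rule, a channel on **Inherit** stays on Legacy while its workspace does, so the fix for that channel is on the workspace's page.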

## What existing users notice after the switch

In channels, the visible difference is that work belongs to the channel, not to whoever asked. Anyone can reply in a thread to steer it, and the result stays where the team can see it and pick it up. Code work is authored by the Claude GitHub App rather than by the requesting user.

By default, a user who never linked a claude.ai account can now hand Claude work in channels. The admin's [access restriction](/docs/claude-tag/admins/restrict-access#restrict-who-can-use-claude) setting decides whether that stays open or narrows to organization members.

## Related resources

* [Glossary: the earlier Claude in Slack](/docs/claude-tag/concepts/glossary#the-earlier-claude-in-slack): what each term meant in the old app versus now
* [Set up Claude Tag](/docs/claude-tag/admins/setup-overview): the new admin-side setup, since per-user setup no longer applies
* [Restrict where Claude Tag operates](/docs/claude-tag/admins/restrict-access): limit Claude to specific channels, for example during a pilot