# Network requirements
Source: https://claude.com/docs/claude-tag/admins/network-requirements

Claude Tag in an Anthropic-hosted environment reaches your services from Anthropic's published outbound IP addresses, over HTTP and HTTPS only.

If your sessions run in an Anthropic-hosted environment and a service you want to connect restricts access by source IP (for example, a data warehouse, an internal API, or a GitHub organization with an IP allow list), add Anthropic's outbound IP addresses to that service's allowlist. For sessions behind a [self-hosted Agent Proxy](/docs/claude-tag/concepts/security-and-data#what-a-self-hosted-agent-proxy-sends-to-anthropic), check [where requests come from](#add-anthropic%E2%80%99s-outbound-ip-addresses-to-your-allowlist). Share this page with the team that manages the allowlist.

## Add Anthropic's outbound IP addresses to your allowlist

In an Anthropic-hosted environment, requests from Claude to your services originate from Anthropic's network. The addresses are on [Anthropic's list of outbound IP addresses](https://platform.claude.com/docs/en/api/ip-addresses#outbound-ip-addresses); check that list when you create the allowlist rule. When sessions run behind a [self-hosted Agent Proxy](/docs/claude-tag/concepts/security-and-data#what-a-self-hosted-agent-proxy-sends-to-anthropic), the requests that the proxy forwards come from your own network. Some requests, such as [GitHub traffic the proxy relays](/docs/claude-tag/concepts/security-and-data#github-traffic-the-proxy-relays), still come from Anthropic's network.
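
The choice of which addresses to allow can be sketched as a small lookup. This is a minimal illustration, not a rule you can deploy: both ranges are placeholders from the RFC 5737 documentation blocks, and the constant, function, and parameter names are hypothetical.

```python
from ipaddress import ip_address, ip_network

# Placeholders (RFC 5737 documentation ranges), NOT real addresses.
# Assumption: you copy the real entries from Anthropic's published list.
ANTHROPIC_OUTBOUND = ["203.0.113.0/24"]
# Assumption: your self-hosted proxy leaves your network from this address.
PROXY_EGRESS = ["198.51.100.10/32"]


def allowlist_for(self_hosted_proxy, still_from_anthropic=False):
    """Hypothetical helper: pick the networks a service should admit.

    still_from_anthropic marks traffic that keeps Anthropic's source
    addresses behind a self-hosted proxy, such as relayed GitHub traffic.
    """
    if self_hosted_proxy and not still_from_anthropic:
        ranges = PROXY_EGRESS
    else:
        ranges = ANTHROPIC_OUTBOUND
    return [ip_network(cidr) for cidr in ranges]


def is_allowed(source_ip, allowlist):
    """Return True if the source address falls inside any allowed network."""
    addr = ip_address(source_ip)
    return any(addr in network for network in allowlist)


hosted = allowlist_for(self_hosted_proxy=False)
print(is_allowed("203.0.113.7", hosted))    # True
print(is_allowed("198.51.100.10", hosted))  # False
```

In practice, the same CIDR entries go into your firewall, load balancer, or the service's own allowlist setting.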

The addresses are shared across Anthropic services, and dedicated per-organization addresses aren't available, so the allowlist entries admit Anthropic's infrastructure as a whole. Your credential's [allowed websites](/docs/claude-tag/admins/add-connections#set-allowed-websites) determine which of *your* systems Claude can call. For GitHub, the repositories you granted to the channel set that scope instead, although git may still be able to clone public repositories you didn't grant; see [Network egress](/docs/claude-tag/concepts/security-and-data#network-egress).

> [!NOTE]
>
> If your Google Cloud project uses VPC Service Controls, an IP-based access level doesn't admit Claude's requests through a BigQuery connection or a Google Cloud identity. Add ingress rules for the [BigQuery connection](/docs/claude-tag/admins/connections/bigquery#allow-the-connection-through-a-vpc-service-controls-perimeter) or the [Google Cloud identity](/docs/claude-tag/admins/federated-access/gcp#allow-the-connection-through-a-vpc-service-controls-perimeter) instead.

## Internet reachability

> [!WARNING]
>
> A connected service that Claude reaches from an Anthropic-hosted environment must accept traffic from the internet (restricted by IP allowlist if you like). A service reachable only inside your private network can't be connected from that environment; private networking such as PrivateLink or VPC peering is not supported.
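
One rough way to spot a private-only service before you try to connect it is to check whether its hostname resolves to a public address. The sketch below uses only the Python standard library; the function names are hypothetical, and it is not a check that Claude Tag provides.

```python
import socket
from ipaddress import ip_address


def resolve(host):
    """Hypothetical helper: return the set of IP addresses for a hostname."""
    return {info[4][0] for info in socket.getaddrinfo(host, None)}


def has_public_address(addresses):
    """Return True if at least one address is globally routable.

    Private (for example 10.0.0.0/8), loopback, and link-local
    addresses all report is_global as False.
    """
    return any(ip_address(addr).is_global for addr in addresses)


print(has_public_address(["10.0.0.5", "192.168.1.20"]))  # False
print(has_public_address(resolve("127.0.0.1")))          # False
```

Run `has_public_address(resolve(...))` from a machine outside your network, because internal DNS can return different answers. A public address is necessary but not sufficient: a firewall can still drop the traffic.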

In an Anthropic-hosted environment, [Agent Proxy](/docs/claude-tag/concepts/agent-identity#agent-proxy) carries HTTP and HTTPS only. A service reachable only over another protocol, such as SSH or a database's native wire protocol, can't be connected; put an HTTP API in front of it instead.
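
A minimal sketch of such an HTTP front end, written as a WSGI app: it exposes one read-only query instead of the database's own protocol. SQLite stands in for your database, and the `/orders` route, the `orders` table, the `make_app` name, and bearer-token authentication are all this example's own choices for illustration.

```python
import hmac
import json
import sqlite3
from urllib.parse import parse_qs


def make_app(db, token):
    """Hypothetical factory: wrap one fixed query in a WSGI app."""
    # This app requires a bearer token in the Authorization header.
    expected = f"Bearer {token}".encode()

    def app(environ, start_response):
        def reply(status, payload):
            body = json.dumps(payload).encode()
            start_response(status, [
                ("Content-Type", "application/json"),
                ("Content-Length", str(len(body))),
            ])
            return [body]

        # Constant-time comparison of the supplied and expected headers.
        supplied = environ.get("HTTP_AUTHORIZATION", "").encode("latin-1")
        if not hmac.compare_digest(supplied, expected):
            return reply("401 Unauthorized", {"error": "unauthorized"})

        # Hypothetical route: only GET /orders is served.
        if environ["REQUEST_METHOD"] != "GET" or environ.get("PATH_INFO") != "/orders":
            return reply("404 Not Found", {"error": "not found"})

        query = parse_qs(environ.get("QUERY_STRING", ""))
        wanted = query.get("status", ["open"])[0]
        # Parameterized query: caller input never becomes SQL text.
        rows = db.execute(
            "SELECT id, status FROM orders WHERE status = ? ORDER BY id", (wanted,)
        ).fetchall()
        return reply("200 OK", [{"id": i, "status": s} for i, s in rows])

    return app


# Sample in-memory data standing in for the real database.
db = sqlite3.connect(":memory:")
db.execute("CREATE TABLE orders (id INTEGER PRIMARY KEY, status TEXT)")
db.executemany("INSERT INTO orders VALUES (?, ?)", [(1, "open"), (2, "closed")])
app = make_app(db, token="example-token")  # placeholder token
```

For a local trial, `wsgiref.simple_server.make_server("127.0.0.1", 8080, app).serve_forever()` serves the app. A real deployment would run it on a production WSGI server behind TLS so the token never travels in plain text.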

## IP allowlist vs. allowed websites

The IP allowlist on your service and the [allowed websites](/docs/claude-tag/admins/add-connections#set-allowed-websites) on a connection are opposite sides of the same boundary:

| | IP allowlist | Allowed websites |
| :- | :- | :- |
| **Who configures it** | Your team, on your service | You, on the connection in Claude |
| **What it decides** | Which networks may reach the service | Which hosts a credential may be sent to |
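
The two controls can be modeled as independent checks that a credentialed request has to pass. This is a simplified sketch, not how Agent Proxy is implemented: the host and IP range are documentation placeholders, and the function names are hypothetical.

```python
from ipaddress import ip_address, ip_network
from urllib.parse import urlsplit

# Set on the connection in Claude. Placeholder host.
ALLOWED_WEBSITES = {"api.example.com"}
# Set on your service. Placeholder range (RFC 5737), not a real address.
IP_ALLOWLIST = [ip_network("203.0.113.0/24")]


def credential_may_be_sent(url):
    """Allowed websites: looks only at the destination host."""
    return urlsplit(url).hostname in ALLOWED_WEBSITES


def service_admits(source_ip):
    """IP allowlist: looks only at the source network."""
    return any(ip_address(source_ip) in net for net in IP_ALLOWLIST)


def passes_both(url, source_ip):
    """A credentialed request needs both sides to agree."""
    return credential_may_be_sent(url) and service_admits(source_ip)


print(passes_both("https://api.example.com/v1", "203.0.113.7"))    # True
print(passes_both("https://other.example.com/v1", "203.0.113.7"))  # False
print(passes_both("https://api.example.com/v1", "192.0.2.1"))      # False
```

Neither check sees the other's input, so configuring one side doesn't replace configuring the other.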

## Events and webhooks

Events from connected services, such as GitHub activity, are delivered directly to Anthropic, so you don't need to configure an inbound listener on your side.

## IP allowlist and tenant restrictions for your Claude organization

Your Claude organization's [IP allowlist](https://platform.claude.com/docs/en/manage-claude/ip-allowlist) and [tenant restrictions](https://support.claude.com/en/articles/13198485-enforce-network-level-access-control-with-tenant-restrictions), available on the Enterprise plan, don't cover the messages people send Claude in Slack. To learn why, see [Controls that aren't available](/docs/claude-tag/admins/restrict-access#controls-that-aren%E2%80%99t-available).

## Related resources

* [Add connections](/docs/claude-tag/admins/add-connections#set-allowed-websites): the allowed-websites setting (the other direction: what Claude is allowed to reach)
* [Allow a host without a credential](/docs/claude-tag/admins/add-connections#allow-a-host-without-a-credential): how hosts become reachable from a channel, including [allow-all egress](/docs/claude-tag/admins/add-connections#allow-all-hosts)
* [How agent identity works](/docs/claude-tag/concepts/agent-identity): how credentials are injected at the network boundary
* [Setup overview](/docs/claude-tag/admins/setup-overview): back to the console flow once the allowlist is in place