# Set a spend limit
Source: https://claude.com/docs/claude-tag/admins/set-spend-limit

Claude Tag channel work bills to your organization's usage balance. Set the spend limit and see what happens when it's reached.

Work Claude does in channels and group DMs bills to your **organization's usage balance**, not to individual seats. The **spend limit** is a cap you set on how much of that balance Claude Tag can use each month.

## How Claude Tag usage is billed

Slack users can work with Claude in channels [without holding a Claude seat](/docs/claude-tag/admins/restrict-access#restrict-who-can-use-claude).

| Work | Bills to | Capped by |
| :- | :- | :- |
| Channel work | Your organization's usage balance | The spend limit, plus any [per-channel limits](/docs/claude-tag/admins/restrict-access#set-spend-limits) |
| [Group DM](/docs/claude-tag/admins/restrict-access#group-dms) work | Your organization's usage balance | The spend limit, plus the [**Default spend limit**](/docs/claude-tag/admins/restrict-access#set-spend-limits), which applies to each group DM |
| Reading a channel or group DM, [deciding whether to reply](/docs/claude-tag/users/when-claude-responds#what-claude-does-with-a-channel-message), and short replies from what Claude already knows | Nothing | Not counted toward any limit. A working session Claude starts from the channel counts as channel work (first row) |
| A one-to-one DM from a member who has connected a Claude account | The sender's own seat | The seat's usual limits, not the spend limit |
| A [one-to-one DM from a member who hasn't connected a Claude account](/docs/claude-tag/admins/restrict-access#direct-messages-from-members-without-a-claude-account) | Your organization's usage balance | The [limits for each member](/docs/claude-tag/admins/restrict-access#limits-on-direct-messages-from-members-without-a-claude-account) |
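
The table can be read as a small lookup. This is a minimal sketch for reasoning about a given piece of work, not how Claude Tag is implemented. The `Work` labels, `billing_for`, and the returned strings are hypothetical names for the table's rows and cells.

```python
from enum import Enum, auto


class Work(Enum):
    """Hypothetical labels for the kinds of work in the billing table."""
    CHANNEL = auto()
    GROUP_DM = auto()
    READ_OR_SHORT_REPLY = auto()
    ONE_TO_ONE_DM = auto()


def billing_for(work: Work, account_connected: bool = False) -> tuple[str, list[str]]:
    """Hypothetical helper: return (what the work bills to, which limits cap it)."""
    if work is Work.CHANNEL:
        return "usage balance", ["spend limit", "per-channel limit, if any"]
    if work is Work.GROUP_DM:
        return "usage balance", ["spend limit", "default spend limit"]
    if work is Work.READ_OR_SHORT_REPLY:
        return "nothing", []
    # Only one-to-one DMs depend on whether the sender connected a Claude account.
    if account_connected:
        return "sender's seat", ["seat limits"]
    return "usage balance", ["per-member limits"]


print(billing_for(Work.ONE_TO_ONE_DM, account_connected=True))
print(billing_for(Work.ONE_TO_ONE_DM, account_connected=False))
```

In this sketch, the sender's account matters only for one-to-one DMs. Channel and group DM work bills to the usage balance no matter who asked.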

## Whether this step is required depends on your plan

| Your plan | What you need to do here |
| :- | :- |
| **Team** | **Required, before anything runs.** A Team plan has no usage balance until it's funded, and Claude won't respond in channels until it is. Buy credits at [`claude.ai/admin-settings/usage`](https://claude.ai/admin-settings/usage), then set a spend limit. |
| **Enterprise (invoiced)** | **Recommended.** Usage bills to your invoice with no upper bound until you set a spend limit. Set one to cap exposure during the pilot. |

## Set the spend limit

Not every organization or admin sees the Claude Tag usage page:

* A trial organization that hasn't enabled usage billing, a single-seat Team plan, or an admin whose role can't view billing is redirected to personal usage settings instead.
* An organization with a hybrid desktop deployment is redirected to personal settings.
* If your organization bills through a reseller, the page isn't available and these steps don't apply. Your organization's usage is funded through the reseller instead.

**1. Open the usage page**

Go to [`claude.ai/admin-settings/usage/claude-tag`](https://claude.ai/admin-settings/usage/claude-tag).

**2. Enter an amount**

Enter an amount in your organization's billing currency. The spend limit resets at the start of each month and applies across every paired workspace. You can change it at any time.

There's no published per-task cost guidance. For a pilot, set a spend limit you're comfortable with for the first month, then watch the per-channel usage breakdown on the same page and adjust. If a promotional credit covers the pilot's usage, that breakdown shows \$0.00. In that case, watch the **List price** column of the **Spend by channel** table at [`claude.ai/analytics/claude-tag`](https://claude.ai/analytics/claude-tag) instead.
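
One way to decide whether to adjust is to project the spend so far out to the end of the month. This is a minimal sketch, assuming usage continues at the same daily rate and that you copy the figures from the pages by hand. The function names and amounts are hypothetical.

```python
import calendar
from datetime import date
from decimal import Decimal


def pilot_spend(usage_page: Decimal, list_price: Decimal, promo_covered: bool) -> Decimal:
    """Hypothetical helper: pick the figure to watch."""
    # Covered usage shows as 0.00 on the usage page, so use the List price column instead.
    return list_price if promo_covered else usage_page


def projected_month_spend(spend_to_date: Decimal, through: date) -> Decimal:
    """Hypothetical helper: linear projection, assuming a constant daily rate."""
    days_in_month = calendar.monthrange(through.year, through.month)[1]
    return spend_to_date * days_in_month / through.day


# Illustrative amounts: a credit-covered pilot, 10 days into a 30-day month.
so_far = pilot_spend(Decimal("0.00"), Decimal("300"), promo_covered=True)
print(projected_month_spend(so_far, date(2026, 4, 10)))  # 900
```

If a projection of the usage page's figure lands above your spend limit, raise the limit or expect Claude to stop before the month ends. Early pilot usage may be uneven, so treat the result as a rough guide.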

## Warnings before the limit is reached

When your organization's Claude Tag usage passes 75% of the monthly spend limit, Claude posts a heads-up in Slack, and it posts another at 90%. A channel with its own [per-channel limit](#per-channel-limits) gets the same two heads-ups for that limit.

* **Where it appears**: at the top level of the channel Claude was working in when usage crossed the threshold, so everyone in the channel sees it, not only the people in the thread that triggered it. Usage in a one-to-one DM with Claude doesn't trigger a heads-up.
* **What it says**: it begins `:warning: Heads up`, names the share of the limit used, and says that an Owner of your Claude organization can raise the limit.
* **How often**: each threshold posts at most once per month for the organization's limit, and at most once per month for each channel's limit. After the limit is raised, the heads-ups can post again on the way to the new limit.
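
The posting rules for a single limit can be sketched as a small tracker. `HeadsUpTracker` and its methods are hypothetical. It leaves out one-to-one DMs.

```python
from dataclasses import dataclass, field

THRESHOLDS = (75, 90)  # percent of the monthly limit


@dataclass
class HeadsUpTracker:
    """Hypothetical model of one limit (the organization's or one channel's)."""
    limit_cents: int
    posted: set[int] = field(default_factory=set)

    def record(self, month_usage_cents: int) -> list[int]:
        """Return the thresholds that post now; each posts once until re-armed."""
        # Integer math avoids rounding.
        due = [
            t for t in THRESHOLDS
            if t not in self.posted and month_usage_cents * 100 > t * self.limit_cents
        ]
        self.posted.update(due)
        return due

    def raise_limit(self, new_limit_cents: int) -> None:
        # After a raise, the heads-ups can post again on the way to the new limit.
        self.limit_cents = new_limit_cents
        self.posted.clear()

    def start_new_month(self) -> None:
        self.posted.clear()


org = HeadsUpTracker(limit_cents=100_000)
print(org.record(76_000))   # [75]
print(org.record(80_000))   # []
print(org.record(91_000))   # [90]
org.raise_limit(200_000)
print(org.record(151_000))  # [75]
```

A channel with its own limit would get a separate tracker, because each threshold posts at most once per month for the organization's limit and at most once per month for each channel's limit.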

## What happens when the spend limit is reached

When usage reaches the spend limit, Claude stops and tells the requester in the thread that it couldn't finish. The requester can ask an admin to raise the limit.

Starting January 1, 2027 (UTC), most organizations' spend limits count usage after any negotiated discount. Before that date, they count usage at list price.

If the [usage page](https://claude.ai/admin-settings/usage/claude-tag) says it shows "list-price spend," your limits count list price. Any discount still applies to your invoice.
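
The sketch that follows shows which amount counts toward the limit. It assumes the negotiated discount is a flat percentage, which may not match your contract. The function name, parameters, and amounts are hypothetical.

```python
from datetime import datetime, timezone
from decimal import Decimal

CUTOVER = datetime(2027, 1, 1, tzinfo=timezone.utc)


def counted_toward_limit(
    list_price: Decimal,
    discount_rate: Decimal,
    at: datetime,
    page_shows_list_price: bool,
) -> Decimal:
    """Hypothetical helper: the amount that counts against a spend limit."""
    # Before the cutover, or when the page says "list-price spend", list price counts.
    if at < CUTOVER or page_shows_list_price:
        return list_price
    # Assumption: the discount is a flat fraction of list price.
    return list_price * (1 - discount_rate)


before = datetime(2026, 12, 31, tzinfo=timezone.utc)
after = datetime(2027, 1, 2, tzinfo=timezone.utc)
print(counted_toward_limit(Decimal("1000"), Decimal("0.20"), before, False))  # 1000
print(counted_toward_limit(Decimal("1000"), Decimal("0.20"), after, False))   # 800.00
```

Under that assumption, the same limit covers more work once discounted usage counts: with a 20% discount, a limit of 1,000 is reached at 1,250 of list-price usage.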

### Rate limits versus the spend limit

The spend limit caps how much your organization is charged. It doesn't change how fast Claude can work. Claude Tag also applies its own throughput limits on how quickly threads can be started and messages delivered, and an organization with many busy channels can hit one while the spend limit still has plenty of room.

When that happens, Claude tells the requester in the thread that it hit a rate limit and names a short wait, usually a few seconds. Re-send the message after the wait. Raising the spend limit doesn't clear a rate limit, and a rate-limited request doesn't spend anything.

| Claude says | Limit reached | What to do |
| :- | :- | :- |
| The spend limit is reached | Spend limit | Raise it on the usage page above |
| It hit the session rate limit, or is rate limited delivering a message | Throughput limit | Wait the few seconds the reply names, then re-send. If your organization hits this often, contact your account team. |
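
A small model makes it clearer that the two limits are independent. This is a sketch only: `Org`, `handle`, and the reply strings are hypothetical, and the spend limit is checked before a task starts, although Claude can also stop partway through one.

```python
from dataclasses import dataclass


@dataclass
class Org:
    """Hypothetical state: amounts in cents, wait in seconds."""
    spend_limit: int
    spent: int = 0
    wait_seconds: int = 0  # above zero while a throughput limit is in effect


def handle(org: Org, cost: int) -> str:
    # A rate-limited request spends nothing.
    if org.wait_seconds > 0:
        return "rate limited"
    # Simplification: checked once, before the task starts.
    if org.spent >= org.spend_limit:
        return "spend limit reached"
    org.spent += cost
    return "done"


org = Org(spend_limit=100_000, wait_seconds=3)
print(handle(org, 500))    # rate limited
org.spend_limit = 500_000  # raising the spend limit doesn't clear the rate limit
print(handle(org, 500))    # rate limited
org.wait_seconds = 0       # the wait has passed, so re-send
print(handle(org, 500))    # done
```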

## Per-channel limits

Per-channel limits and the per-channel spend breakdown are on the same usage page. See [Set spend limits](/docs/claude-tag/admins/restrict-access#set-spend-limits) for the full set of controls.
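
Channel work is capped by both the spend limit and any per-channel limit, so the tighter of the two decides how much room a channel has left. This is a minimal sketch of that arithmetic; `channel_headroom` and the amounts are hypothetical.

```python
from typing import Optional


def channel_headroom(
    org_limit: int,
    org_spent: int,
    channel_limit: Optional[int],
    channel_spent: int,
) -> int:
    """Hypothetical helper: spend left for one channel this month, in cents."""
    headroom = org_limit - org_spent
    # Pass the channel's own limit, or the Default spend limit if it doesn't have its own.
    # None means neither applies, so only the organization's cap counts.
    if channel_limit is not None:
        headroom = min(headroom, channel_limit - channel_spent)
    return max(headroom, 0)


print(channel_headroom(100_000, 40_000, 20_000, 15_000))  # 5000 (channel limit is tighter)
print(channel_headroom(100_000, 98_000, 20_000, 15_000))  # 2000 (spend limit is tighter)
```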

## Attribute costs by channel

In claude.ai you see spend per channel, not per user. Channel work bills to your organization's usage balance, not to any user's seat.

The usage page at [`claude.ai/admin-settings/usage/claude-tag`](https://claude.ai/admin-settings/usage/claude-tag) shows spend broken down by channel. Usage covered by a promotional credit isn't counted there and shows as \$0.00. To see each channel's list-price spend for the current month including covered usage, use the **List price** column of the **Spend by channel** table at [`claude.ai/analytics/claude-tag`](https://claude.ai/analytics/claude-tag).

To attribute spend to teams or departments for showback or chargeback reporting, structure channels so each maps to one team or department, and give those channels [their own scopes](/docs/claude-tag/admins/attach-to-scope). The per-channel breakdown then reads as your per-team report, and per-channel spend limits act as team-level budgets.
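
If a team owns more than one channel, you can roll the per-channel figures up yourself. This is a minimal sketch, assuming you copy the amounts from the breakdown by hand. The channel names, team names, amounts, and `spend_by_team` are hypothetical.

```python
from collections import defaultdict
from decimal import Decimal

# Hypothetical mapping: each channel belongs to exactly one team.
TEAM_BY_CHANNEL = {
    "#support-emea": "Support",
    "#support-us": "Support",
    "#eng-platform": "Engineering",
}


def spend_by_team(spend_by_channel: dict[str, Decimal]) -> dict[str, Decimal]:
    """Sum channel spend per team; unmapped channels go to "Unassigned"."""
    totals: defaultdict[str, Decimal] = defaultdict(Decimal)
    for channel, amount in spend_by_channel.items():
        totals[TEAM_BY_CHANNEL.get(channel, "Unassigned")] += amount
    return dict(totals)


report = spend_by_team({
    "#support-emea": Decimal("120.50"),
    "#support-us": Decimal("80.25"),
    "#eng-platform": Decimal("310.00"),
    "#random": Decimal("4.10"),
})
print(report["Support"])  # 200.75
```

The "Unassigned" bucket keeps the team totals equal to the channel totals and shows which channels still need an owner.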

Organizations on a Claude Enterprise plan can also use the Analytics API, which attributes Claude's channel work to individual Slack users, to pull channel spend per user. See [Attribute costs to users](/docs/claude-tag/admins/attribute-costs).

One-to-one DMs are separate. A DM from a member who has connected a Claude account bills to the sender's own seat, not to the organization's usage balance. A [DM from a member who hasn't connected a Claude account](/docs/claude-tag/admins/restrict-access#direct-messages-from-members-without-a-claude-account) can bill to the organization's usage balance.

## See spend by kind of work

The analytics page at [`claude.ai/analytics/claude-tag`](https://claude.ai/analytics/claude-tag) splits channel spend into four categories, so you can see which kind of work is driving spend. Each billed category shows its share of channel spend over the period you pick; Monitoring shows as not billed. The shares are approximate, so use your invoice for exact amounts. The page refreshes once a day, so today's activity appears tomorrow and a new month is empty until its first complete day.

* **Engaged**: threads where someone @-mentioned Claude, replied to Claude, or asked it for a reminder
* **Proactive**: work Claude picked up or started on its own, before anyone addressed it
* **Scheduled**: recurring scheduled work
* **Monitoring**: Claude reading the channels it belongs to, which isn't billed

When Claude reads a channel it belongs to, whether or not anyone tags it, the reading doesn't draw from the usage balance. When Claude starts a working session on its own, that session bills to the balance under Proactive. To stop Claude from starting work on its own in a channel, turn off the channel's [Respond automatically](/docs/claude-tag/users/when-claude-responds#turn-automatic-replies-on-or-off) setting. One-to-one DMs from members who have connected a Claude account aren't included in the split, because they bill to the sender's seat.
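
The shares can be pictured as each billed category's portion of the billed total, with Monitoring left out. This is a minimal sketch of that reading, not the page's actual calculation. `category_shares` and the amounts are hypothetical.

```python
BILLED = ("Engaged", "Proactive", "Scheduled")


def category_shares(spend: dict[str, int]) -> dict[str, str]:
    """Hypothetical helper: share of channel spend per category."""
    total = sum(spend.get(category, 0) for category in BILLED)
    shares = {
        category: f"{spend.get(category, 0) / total:.0%}"
        for category in BILLED
    }
    # Monitoring isn't billed, so it has no share of the total.
    shares["Monitoring"] = "not billed"
    return shares


print(category_shares({"Engaged": 600, "Proactive": 300, "Scheduled": 100}))
```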

## Related resources

* [Verify your setup](/docs/claude-tag/admins/setup-overview#verify-your-setup): run a first task in a channel
* [Restrict where Claude Tag operates](/docs/claude-tag/admins/restrict-access#set-spend-limits): per-channel limits and the usage page in full