# Set up Claude Tag for on-call
Source: https://claude.com/docs/claude-tag/admins/setup-oncall

Put Claude on call for incident response in Slack: run setup at claude.ai/oncall, pick or auto-join incident channels, and cap spend.

Claude Tag on-call adds Claude to your team's incident response in Slack. Claude watches your monitoring tools and posts what it finds, or joins your incident channels and investigates with your team. Your team keeps its own on-call rotation, and Claude works alongside whoever is on call. You set up on-call for your whole organization at [`claude.ai/oncall`](https://claude.ai/oncall).

On-call is available on the Team and Enterprise plans. Who can open [`claude.ai/oncall`](https://claude.ai/oncall) and run setup depends on your plan.

* **Team plan:** any member of your organization. A change that affects the whole organization is saved only if your account has permission to make it.
* **Enterprise plan:** an Owner or a [Claude Tag admin](/docs/claude-tag/admins/restrict-access#delegate-claude-tag-administration), meaning a member whose custom role sets **Claude Tag Admin** to **Can manage**. Other members, including those with the built-in **Admin** role and [channel managers](/docs/claude-tag/admins/restrict-access#delegate-channel-setup-to-channel-managers), don't see **On-call** in the **Code** sidebar and can't open setup.
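
The plan rules above can be sketched as a single check. This is an illustration of the rules, not a real API: `Member`, `can_open_setup`, and the string values for plans, roles, and settings are all hypothetical names. It covers only who can open setup, not whether a given change is saved.

```python
from dataclasses import dataclass


@dataclass(frozen=True)
class Member:
    """Hypothetical member record; fields and values are assumptions."""

    role: str  # for example "owner", "admin", or "member"
    claude_tag_admin: str = "none"  # custom-role setting, for example "can_manage"


def can_open_setup(plan: str, member: Member) -> bool:
    """Hypothetical helper: can this member open on-call setup?"""
    if plan == "team":
        # Any member can open setup on the Team plan.
        return True
    if plan == "enterprise":
        # The built-in Admin role isn't enough without the custom-role setting.
        return member.role == "owner" or member.claude_tag_admin == "can_manage"
    # On-call is available only on the Team and Enterprise plans.
    return False
```

In this sketch, `Member("admin")` passes on the Team plan and fails on the Enterprise plan.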

## What an on-call is

Your organization's on-call is an [Access bundle](/docs/claude-tag/concepts/glossary#access-bundle) carrying the connections, repositories, and skills Claude uses for incident work. The bundle attaches to the channels you pick during setup, and any [routines](/docs/claude-tag/concepts/glossary#routine) you schedule in those channels, like a morning incident digest, run alongside it. Setup builds the bundle, and afterward you edit it in [Give Claude access](/docs/claude-tag/admins/add-connections).
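
One way to picture this is a minimal sketch in which several channels point at one bundle while each channel keeps its own routines. The classes, fields, and sample values are hypothetical, and the sketch assumes default access with no per-channel changes.

```python
from dataclasses import dataclass, field


@dataclass
class AccessBundle:
    """Hypothetical model of what the on-call carries."""

    connections: list[str] = field(default_factory=list)
    repositories: list[str] = field(default_factory=list)
    skills: list[str] = field(default_factory=list)


@dataclass
class Channel:
    """Hypothetical channel: the bundle is shared, routines are per channel."""

    name: str
    bundle: AccessBundle
    routines: list[str] = field(default_factory=list)


# Sample names are made up for illustration.
oncall = AccessBundle(connections=["monitoring-tool"])
alerts = Channel("alerts", oncall, routines=["morning incident digest"])
incident = Channel("incident-db", oncall)

# Assumption: with default access, one edit to the bundle reaches both channels.
oncall.repositories.append("example-service")
```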

Setup offers two ways for Claude to work, and you can use either or both.

* **Watch your alerts.** Claude watches your monitoring tools and posts what it finds in a channel you choose.
* **Join incident channels.** Claude joins the incident channels you pick and investigates alongside your team, without waiting to be tagged. If you set a channel-name prefix, like `incident-`, Claude also joins public channels whose names match it.

On-call work is billed to your organization as usage. You can cap it with a monthly spend limit. [Set a spend limit](/docs/claude-tag/admins/set-spend-limit) covers what counts toward the limit and what happens when it's reached.

## Run setup

Go to [`claude.ai/oncall`](https://claude.ai/oncall), or open [**Code**](https://claude.ai/code) in claude.ai and click **On-call** in its sidebar. The page shows one on-call for your whole organization, so anyone else who can open it sees the same settings.

The page opens with setup cards for your organization's shared on-call. The cards cover what Claude needs for incident work, such as connecting monitoring and alerting tools, granting access to repositories, and picking the Slack channels Claude works in. The only required step is adding a Slack channel or a channel-name prefix. After that, click the **Done** button at the top of the page to leave setup.

If you'd rather be interviewed than work through the cards yourself, click the **Chat to set up on-call** button. Claude asks how your team runs incidents and sets up the on-call from your answers.

## Channels Claude joins

During setup you pick the Slack channels where Claude does its on-call work. You can name channels directly, set a channel-name prefix, or both.

* **Pick channels.** Choose the channels Claude should work in. To add a private channel, type `/invite @Claude` in that channel in Slack.
* **Set a channel-name prefix.** With a prefix like `incident-`, Claude joins matching channels automatically, so a channel opened mid-incident gets Claude without anyone adding it.

With a prefix set, Claude joins a public channel when the channel is created with, or renamed to, a matching name. When an Owner adds the prefix at [`claude.ai/oncall`](https://claude.ai/oncall), Claude also joins up to 20 matching public channels that already exist. A prefix never adds Claude to a private channel or to a channel shared with another organization.
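
A minimal sketch of these join rules follows, with hypothetical names (`Channel`, `auto_joins`, `existing_channels_joined`).

```python
from dataclasses import dataclass

EXISTING_CHANNEL_LIMIT = 20


@dataclass(frozen=True)
class Channel:
    """Hypothetical channel record; field names are assumptions."""

    name: str
    private: bool = False
    shared_with_other_org: bool = False


def auto_joins(channel: Channel, prefix: str) -> bool:
    """Rule for a channel that was just created or renamed."""
    return (
        channel.name.startswith(prefix)
        and not channel.private
        and not channel.shared_with_other_org
    )


def existing_channels_joined(existing: list[Channel], prefix: str) -> int:
    """Maximum number of existing channels joined when an Owner adds the prefix."""
    matches = [channel for channel in existing if auto_joins(channel, prefix)]
    return min(len(matches), EXISTING_CHANNEL_LIMIT)
```

For example, with 25 existing public `incident-` channels, this sketch returns 20, so at least 5 are left out.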

By default, a matching channel gets the on-call's connections, repositories, and skills once Claude is in it, as long as the channel has no guests and isn't shared with another workspace or organization. To add Claude to a matching channel it didn't join automatically, type `/invite @Claude` in that channel in Slack. Claude doesn't operate in channels that your organization has [turned off or blocked by name](/docs/claude-tag/admins/restrict-access#block-or-auto-join-channels-by-name).
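
Joining a channel and receiving the on-call's access are separate conditions. This minimal sketch shows the second one under default settings; `ChannelState`, its fields, and `gets_oncall_access` are hypothetical names.

```python
from dataclasses import dataclass


@dataclass(frozen=True)
class ChannelState:
    """Hypothetical channel record; field names are assumptions."""

    name: str
    claude_is_member: bool
    has_guests: bool = False
    shared: bool = False  # shared with another workspace or organization
    blocked: bool = False  # turned off or blocked by name


def gets_oncall_access(channel: ChannelState, prefix: str) -> bool:
    """Default rule for a channel covered by a prefix (assumes no overrides)."""
    if channel.blocked:
        return False
    if not (channel.name.startswith(prefix) and channel.claude_is_member):
        return False
    # Guests or sharing keep the default access from applying.
    return not channel.has_guests and not channel.shared
```

In this sketch, a matching channel with a guest gets no default access even when Claude is in it.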

A prefix matches channel names literally, so wildcards aren't accepted. It can contain lowercase letters, numbers, hyphens, periods, and underscores, must be 3 to 79 characters long, and must start with a letter or number.
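
To check a prefix before you enter it, these rules can be written as a regular expression. This is a minimal sketch, assuming "letters" and "numbers" mean ASCII `a-z` and `0-9`; `is_valid_prefix` and `matches_prefix` are hypothetical helpers, not the product's own validator.

```python
import re

# One leading letter or number, then 2 to 78 more allowed characters (3 to 79 total).
# Assumption: letters and numbers are ASCII only.
PREFIX_PATTERN = re.compile(r"[a-z0-9][a-z0-9._-]{2,78}")


def is_valid_prefix(prefix: str) -> bool:
    """Hypothetical helper: does the whole string follow the prefix rules?"""
    return PREFIX_PATTERN.fullmatch(prefix) is not None


def matches_prefix(channel_name: str, prefix: str) -> bool:
    """Hypothetical helper: literal comparison, so a period matches only a period."""
    return channel_name.startswith(prefix)


print(is_valid_prefix("incident-"))   # True
print(is_valid_prefix("incident-*"))  # False: wildcards aren't accepted
print(matches_prefix("sevx1-db", "sev.1"))  # False: the period is literal
```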

## Manage the on-call after setup

Claude is on call in the channels you chose and in the channels it joins through a [channel-name prefix](#channels-claude-joins). The on-call's connections, repositories, and skills make up its [Access bundle](/docs/claude-tag/concepts/glossary#access-bundle). To change the on-call later, go to [`claude.ai/oncall`](https://claude.ai/oncall). Outside setup, these roles manage the on-call's Access bundle:

* **Owner:** edit the bundle in [Give Claude access](/docs/claude-tag/admins/add-connections), [set per-channel access](/docs/claude-tag/admins/attach-to-scope), and [change the monthly spend limit](/docs/claude-tag/admins/set-spend-limit)
* **[Claude Tag admin](/docs/claude-tag/admins/restrict-access#delegate-claude-tag-administration), on the Enterprise plan:** edit the bundle and set per-channel access
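
The two roles differ in one action, the spend limit. A minimal sketch of the list above as a lookup, assuming roles that aren't listed have none of these actions outside setup; the role, plan, and action strings and `can_manage` are hypothetical names.

```python
# Hypothetical role and action names that mirror the documented permissions.
ACTIONS_BY_ROLE = {
    "owner": {"edit_bundle", "set_channel_access", "change_spend_limit"},
    "claude_tag_admin": {"edit_bundle", "set_channel_access"},
}


def can_manage(role: str, plan: str, action: str) -> bool:
    """Hypothetical helper: can this role take this action outside setup?"""
    if role == "claude_tag_admin" and plan != "enterprise":
        # This role applies on the Enterprise plan only.
        return False
    # Assumption: unlisted roles have none of these actions.
    return action in ACTIONS_BY_ROLE.get(role, set())
```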

## Related resources

* [Set up Claude Tag](/docs/claude-tag/admins/setup-overview): the standard setup steps, and how to verify your setup afterward
* [How agent identity works](/docs/claude-tag/concepts/agent-identity): why Claude gets its own accounts in your tools
* [Watch monitors and alerts](/docs/claude-tag/users/use-cases/watch-monitors): what Claude's monitoring work looks like in a channel