# Set up Claude Tag
Source: https://claude.com/docs/claude-tag/admins/setup-overview

Set up Claude Tag for your organization: pair your Slack workspace, add Claude to channels, launch, give Claude access to your tools, and check that it works.

[Claude Tag](https://claude.com/product/tag) is Claude working in your team's Slack channels. Setup connects Claude to your Slack workspace and turns Claude Tag on. You give Claude access to your other tools, like your issue tracker or data warehouse, after setup. Running setup requires the Owner role in a Claude organization on a Team or Enterprise plan.

Go to [`claude.ai/admin-settings/claude-tag`](https://claude.ai/admin-settings/claude-tag) and click **Start setup** (or **Resume setup** if you started earlier). The setup page walks you through these steps in order:

1. [Pair your Slack workspace](#pair-your-slack-workspace): install the Slack app and redeem a pairing code
2. [Connect GitHub](#connect-github): appears only when your organization hasn't installed the Claude GitHub App, and you can skip it
3. [Buy usage credits](#buy-usage-credits): appears only when your organization is on a Team or self-serve Enterprise plan, pays by card in US dollars, and has no usage credits, and you can skip it
4. [Launch Claude Tag](#launch-claude-tag): add Claude to channels and turn Claude Tag on
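
Two of these four steps are conditional, so the sequence differs between organizations. The following is a minimal sketch of the conditions described on this page, useful for predicting which steps you'll see. The `Organization` class, its fields, and both functions are hypothetical names for illustration, not a Claude API.

```python
from dataclasses import dataclass


@dataclass(frozen=True)
class Organization:
    # Hypothetical fields that stand in for facts about your organization.
    team_or_self_serve_enterprise: bool
    has_github_app: bool
    pays_by_card_in_usd: bool
    has_usage_credits: bool


def setup_steps(org: Organization) -> list[str]:
    """Return the steps the setup page should show, in order."""
    steps = ["Pair your Slack workspace"]
    # Offered only when the Claude GitHub App isn't installed yet.
    if not org.has_github_app:
        steps.append("Connect GitHub")
    # Offered only when all three billing conditions hold.
    if (
        org.team_or_self_serve_enterprise
        and org.pays_by_card_in_usd
        and not org.has_usage_credits
    ):
        steps.append("Buy usage credits")
    steps.append("Launch Claude Tag")
    return steps


def launch_shows_spend_limit(org: Organization) -> bool:
    """The launch step omits the spend limit picker after a credits step."""
    return "Buy usage credits" not in setup_steps(org)


# Hypothetical Team organization with the GitHub App and no credits.
example = Organization(True, True, True, False)
print(setup_steps(example))
# ['Pair your Slack workspace', 'Buy usage credits', 'Launch Claude Tag']
```

In this example the launch step has no spend limit picker, so the organization sets its limit after launch.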

If you leave after pairing a workspace, click **Resume setup** to continue from the next step. Your choices on the launch step aren't saved until you click **Launch Claude Tag**.

When you've launched, [give Claude access to your tools](#give-claude-access-to-your-tools) and [verify your setup](#verify-your-setup).

> [accordion] Before you start: check that you have what setup needs
>
> | Prerequisite | Why you need it | If you don't have it |
> | :- | :- | :- |
> | A **Team or Enterprise plan** on claude.ai | Claude Tag is available on Team and Enterprise plans, on Anthropic's first-party service. It isn't available on individual plans (Free, Pro, Max, or Ultra), or for third-party deployments. | Start a Team or Enterprise plan at [claude.com/pricing](https://claude.com/pricing) |
> | A Claude organization **without Zero Data Retention (ZDR), customer-managed encryption (CMEK), or the HIPAA configuration for Claude Code (local mode) and Cowork (local mode)** | Claude Tag stores channel memory and session transcripts, which ZDR doesn't permit. A CMEK policy and the HIPAA configuration don't allow Claude Tag either. | Claude Tag isn't available to organizations with any of these. See [Healthcare organizations](/docs/claude-tag/admins/healthcare#plan-and-organization-requirements) |
> | **Owner** role in the Claude organization you're setting up | Setup pairs a workspace and turns Claude Tag on, and only an Owner can do either. Roles are per organization, so being an Owner elsewhere doesn't carry over. | Ask an Owner to run setup, or have one promote you at [`claude.ai/admin-settings/members`](https://claude.ai/admin-settings/members) |
> | A **Slack workspace admin** | Running `@Claude connect` requires a Slack workspace admin; installing the app usually does too. | If that's someone else, [send them the install request](#if-you-re-not-the-slack-workspace-admin) early (app approval can take time), and plan to be online together when you pair; pairing codes expire 15 minutes after they're issued |
> | **Usage credits** (Team plans) | Channel work draws from your organization's usage balance; on a Team plan nothing runs until credits are loaded. | Buy credits at [`claude.ai/admin-settings/usage`](https://claude.ai/admin-settings/usage) |
> | A **public channel** for Claude to join | The launch step asks you to select at least one public channel, and you can [verify your setup](#verify-your-setup) there. | Create a public Slack channel for the pilot, or pick any existing one |
>
> If any of your services restrict traffic by IP, file the [network requirements](/docs/claude-tag/admins/network-requirements) request with your network team early; in many organizations, IP allowlist changes take days to approve.
>
> If you see **View setup guide** and **Go to chat** buttons instead of **Start setup**, your signed-in account can't run setup. See [Common setup issues](#common-setup-issues).
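
The prerequisites fall into two groups: policies that rule Claude Tag out, and gaps you can close before setup. A minimal sketch of that split, assuming you fill in the facts by hand. The `Readiness` class, its fields, and the short policy labels are hypothetical, not values Claude exposes.

```python
from dataclasses import dataclass

# Hypothetical labels for the policies that make Claude Tag unavailable.
BLOCKING_POLICIES = {"ZDR", "CMEK", "HIPAA"}


@dataclass(frozen=True)
class Readiness:
    # Hypothetical fields, one per row of the prerequisites table.
    plan: str
    policies: frozenset
    role: str
    slack_admin_available: bool
    has_usage_credits: bool
    has_public_channel: bool


def check_readiness(r: Readiness) -> tuple[list[str], list[str]]:
    """Return (blocking policies, tasks to finish before setup)."""
    blockers = sorted(r.policies & BLOCKING_POLICIES)
    tasks = []
    if r.plan not in {"Team", "Enterprise"}:
        tasks.append("Start a Team or Enterprise plan")
    if r.role != "Owner":
        tasks.append("Ask an Owner to run setup or promote you")
    if not r.slack_admin_available:
        tasks.append("Send the Slack admin the install request")
    # The table lists usage credits as a prerequisite for Team plans.
    if r.plan == "Team" and not r.has_usage_credits:
        tasks.append("Buy usage credits")
    if not r.has_public_channel:
        tasks.append("Create or pick a public channel")
    return blockers, tasks


blockers, tasks = check_readiness(
    Readiness("Team", frozenset(), "Owner", False, False, True)
)
print(blockers)  # []
print(tasks)  # ['Send the Slack admin the install request', 'Buy usage credits']
```

Check the blockers first: if that list isn't empty, finishing the other tasks won't make Claude Tag available.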

> [!NOTE]
>
> If your team already used the earlier Claude in Slack, the same steps apply and your existing app stays; see [Migrate from the earlier app](/docs/claude-tag/admins/migrate-from-earlier) for what changes.

## Pair your Slack workspace

Install the Claude app in Slack, get a pairing code from Slack, and paste it on the setup page.

**1. Add the Claude app to Slack**

**Where:** the Slack Marketplace, at [claude.com/claude-for-slack](https://claude.com/claude-for-slack).

Click **Add the Claude app** on the setup page to open the listing, then click **Add to Slack** and approve the permissions. If the app is already installed, click **Add to Slack** anyway: you reinstall over the existing app with its current permissions and keep your settings.

On Slack Enterprise Grid, installing takes two Slack actions. See [Set up Claude Tag on Enterprise Grid](/docs/claude-tag/admins/workspaces#set-up-claude-tag-on-enterprise-grid) for the steps.

**2. Send @Claude connect in any channel**

**Where:** Slack, in the workspace you just installed the app in.

Open any channel and add Claude to it with `/invite @Claude`. Then send `@Claude connect` as a new message with no other text. Claude replies in the channel with a message only you can see, containing the pairing code:

> Connect **this workspace** (Acme) to your Claude organization for billing: have a Claude **organization admin** redeem this code in Claude admin settings. The code works once and expires in 15 minutes.
>
> `workspace_a1b2c3d4e5f6a7b8c9d0e1f2a3b4c5d6`
>
> *Once connected, Claude usage in this workspace is billed to that organization.*

Only a Slack workspace admin (or Grid org admin) can run this command; anyone else gets a message naming who to ask.

If you skip the invite, Slack shows you a notice that Claude isn't in the channel, with an **Add Them** button. Click it, then send `@Claude connect` again.

**3. Paste the pairing code**

**Where:** the Claude Tag setup page at [`claude.ai/admin-settings/claude-tag`](https://claude.ai/admin-settings/claude-tag).

Paste the pairing code Claude sent into the **Paste the pairing code** field. **Connected to** followed by your workspace name appears under it when the code is accepted.

**4. Click Pair workspace**

The setup page continues to the next step that applies to your organization.

Pairing covers the whole workspace. Claude doesn't answer mentions in Slack until you finish [Launch Claude Tag](#launch-claude-tag). A mention before then gets a notice that starts "Claude isn't on in this channel yet."

After launch, people can tag Claude in any channel it has joined. To keep Claude to certain channels, see [Limit Claude Tag to specific channels](/docs/claude-tag/admins/restrict-access#limit-claude-tag-to-specific-channels).

> [accordion] If you're not the Slack workspace admin
>
> Only a Slack workspace admin can run `@Claude connect`, and in most workspaces only an admin can install the app. If that's not you, send the Slack admin the message below and have them return the pairing code:
>
> ```text wrap theme={null}
> Please install the Claude app (https://claude.com/claude-for-slack) in [workspace]. When that's done, let me know a time that works for the next part: in any channel, run /invite @Claude, then post "@Claude connect" with no other text and send me the code it returns. Pick a channel that belongs to just [workspace]. The code expires 15 minutes after Claude posts it, so I'll redeem it right away. What it can access: https://claude.com/docs/claude-tag/admins/for-slack-admins
> ```

> [accordion] If your Slack is on Enterprise Grid
>
> When a Slack Org Owner or Org Admin sends `@Claude connect`, the reply includes two codes. One begins `workspace_` and pairs only the workspace the admin sent the command in, and one begins `enterprise_` and pairs the whole Grid. Paste the `enterprise_` code. See [Pair an Enterprise Grid](/docs/claude-tag/admins/workspaces#pair-an-enterprise-grid).
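
The rules for pairing codes (prefer the `enterprise_` code when the reply has one, and redeem within 15 minutes) can be sketched as follows. The function names and the sample reply text are hypothetical.

```python
import re
from datetime import datetime, timedelta
from typing import Optional

CODE_LIFETIME = timedelta(minutes=15)

# Codes begin with workspace_ or enterprise_.
CODE_PATTERN = re.compile(r"\b(workspace|enterprise)_\S+")


def pick_code(reply: str) -> Optional[str]:
    """Return the enterprise_ code if present, else the workspace_ code."""
    codes = {m.group(1): m.group(0) for m in CODE_PATTERN.finditer(reply)}
    return codes.get("enterprise") or codes.get("workspace")


def still_valid(issued_at: datetime, now: datetime) -> bool:
    """True while less than 15 minutes have passed since the code was issued."""
    return now - issued_at < CODE_LIFETIME


# Hypothetical reply text with shortened, made-up codes.
grid_reply = "Workspace: workspace_a1b2c3 Grid: enterprise_d4e5f6"
print(pick_code(grid_reply))  # enterprise_d4e5f6

issued = datetime(2025, 1, 15, 10, 0)
print(still_valid(issued, issued + timedelta(minutes=16)))  # False
```

The time check doesn't cover reuse: a code works once, so a code that was already redeemed fails even inside the window.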

## Buy usage credits

**Where:** the Claude Tag setup page at [`claude.ai/admin-settings/claude-tag`](https://claude.ai/admin-settings/claude-tag).

Claude's work in channels draws from your organization's usage balance, and this step adds credits to that balance. The setup page shows the step only when your organization is on a Team or self-serve Enterprise plan, pays by card in US dollars, and has no usage credits.

Enter an amount and click **Buy now** to charge your organization's saved payment method. To continue without buying, click **Skip**, then buy credits at [`claude.ai/admin-settings/usage`](https://claude.ai/admin-settings/usage) before your team starts tagging Claude.

## Launch Claude Tag

**Where:** the Claude Tag setup page at [`claude.ai/admin-settings/claude-tag`](https://claude.ai/admin-settings/claude-tag).

On the launch step, you add Claude to channels and turn Claude Tag on. You also set a monthly spend limit here, unless setup included the [**Buy usage credits**](#buy-usage-credits) step.

The spend limit caps how much of your organization's usage balance Claude Tag can use each month.

* **Channel work**: draws from that balance, not from individual seats.
* **Direct messages (DMs)**: one-to-one DMs from a member who has connected a Claude account run on that member's own claude.ai account and aren't capped by this limit. For members who haven't connected one, see [Direct messages from members without a Claude account](/docs/claude-tag/admins/restrict-access#direct-messages-from-members-without-a-claude-account).
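
As a rough illustration of these two cases, the sketch below computes how much of a monthly limit is left. The event kinds, the dollar amounts, and the function names are hypothetical, and it deliberately leaves out DMs from members without a connected account, which follow their own rules.

```python
from decimal import Decimal
from typing import Optional

# Hypothetical event kinds mapped to whether they count toward the limit.
COUNTS_TOWARD_LIMIT = {
    "channel": True,  # draws from the organization's usage balance
    "dm_connected_account": False,  # runs on the member's own account
}


def capped_spend(events: list[tuple[str, Decimal]]) -> Decimal:
    """Sum the cost of events that count; unknown kinds raise KeyError."""
    return sum(
        (cost for kind, cost in events if COUNTS_TOWARD_LIMIT[kind]),
        Decimal("0"),
    )


def remaining(
    limit: Optional[Decimal], events: list[tuple[str, Decimal]]
) -> Optional[Decimal]:
    """Return the unspent part of the limit; None stands for Unlimited."""
    if limit is None:
        return None
    return max(limit - capped_spend(events), Decimal("0"))


# Made-up usage for one month, in US dollars.
month = [
    ("channel", Decimal("1200")),
    ("dm_connected_account", Decimal("80")),
    ("channel", Decimal("300")),
]
print(remaining(Decimal("2500"), month))  # 1000
```

The DM doesn't reduce the remainder, because only the two channel events draw from the organization's balance.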

**1. Set monthly spend limits**

If setup included the [**Buy usage credits**](#buy-usage-credits) step, the launch step has no spend limit picker. Set a limit after launch at [`claude.ai/admin-settings/usage/claude-tag`](https://claude.ai/admin-settings/usage/claude-tag).

Otherwise, choose from `$500`, `$1,000`, `$2,500`, `$5,000`, **Unlimited**, or **Custom** (a US-dollar amount up to `$1,000,000`). `$2,500` is preselected unless your organization already has a Claude Tag spend limit. Usage bills against your organization's balance up to that amount each month. See [Set a spend limit](/docs/claude-tag/admins/set-spend-limit) for what counts toward the cap, per-channel limits, and what users see when it's reached.

**2. Add Claude to your channels**

Choose which channels Claude joins when you launch.

* **If the launch step lists public channels from the workspace you paired**: select at least one. **Launch Claude Tag** stays unavailable until you do. Claude joins the channels you selected when you launch, so people can tag it there right away.
* **If the launch step shows no channel list**: launch, then run `/invite @Claude` in a channel in Slack.

To add Claude to a private channel, or to more channels later, run `/invite @Claude` in that channel.

**3. Let members know they can now tag Claude**

If you paired a whole Enterprise Grid, skip this step. The launch step doesn't show this toggle, launching doesn't DM members, and the admin page has no row for sending those DMs.

Otherwise, the **Let members know they can now tag Claude** toggle is on by default. After launch, Claude DMs each member of the workspace to help them get started. Those DMs don't count toward your usage. Turn the toggle off to skip them.

The admin page has a matching row, **Let people know they can talk to Claude**. To send the DMs from the admin page, select **Notify members now** on that row and confirm. The row reads **Members notified** once the DMs have gone out.

**4. Click Launch Claude Tag**

Claude Tag turns on, and Claude starts answering mentions in the channels it has joined in the workspace you paired. The setup page shows **You're set**. Click **Done** to open the Claude Tag admin page.

To stop before launching, leave the setup page. Your pairing is saved, but your choices on the launch step aren't.

## Give Claude access to your tools

After launch, Claude reaches your other tools through personal connectors and through access you give Claude itself.

* **Personal connectors**: Claude can use a member's own claude.ai connectors for that member's requests in a channel. You don't connect anything for these. See [Personal connectors in channels](/docs/claude-tag/concepts/personal-connectors) for how members approve that use.
* **Access you give Claude**: you connect a tool on the Claude Tag admin page with credentials that belong to Claude rather than to a person. Claude then works in that tool and can use it for [work it starts on its own](/docs/claude-tag/users/proactivity).

### Connect GitHub

When your organization hasn't installed the Claude GitHub App, the setup page offers a **Connect GitHub** step after you pair your workspace. To connect GitHub later, click **Skip** on that step.

Connect GitHub if your team will ask Claude to work on code. Claude reaches GitHub through the [Claude GitHub App](/docs/claude-tag/admins/configure-github). Only an owner of your GitHub organization can install it.

[Link your GitHub organization](/docs/claude-tag/admins/configure-github#link-your-github-organization) to install the app, then [grant repositories](/docs/claude-tag/admins/configure-github#grant-repository-access).

### Create accounts for Claude's other tools

**Where:** your company's email admin console and each tool you're connecting, then the Claude Tag admin page at [`claude.ai/admin-settings/claude-tag`](https://claude.ai/admin-settings/claude-tag).

In each tool other than GitHub, Claude works through an account of its own, so you can see what it did in that tool's logs and cut off its access without touching anyone else's. You give Claude an email address, add it to each tool as a member, then sign in as Claude and create an API key. [How agent identity works](/docs/claude-tag/concepts/agent-identity) has the full model.

Work through one tool end to end before starting the next.

**1. Create an email address for Claude**

In your company's email admin console, create a new user for Claude with any address, for example `claude@yourcompany.example.com`, the same way you'd create a mailbox for a new hire. Every tool invitation and verification email for Claude lands in that inbox.

**2. Add Claude to the tool as a member**

In the tool's member or user settings, invite `claude@yourcompany.example.com` the way you'd add a new teammate. Open the invitation from Claude's inbox and finish creating the account, including a password. Give the account the narrowest role that covers the work, read-only where the tool offers it.

If the tool offers service accounts, create one in the tool's admin settings instead of inviting the email address, and scope it to read-only access or to the specific project.

**3. Create an API key in Claude's account**

Sign in to the tool as Claude and create the credential named in that tool's [connection guide](/docs/claude-tag/admins/connections/overview), usually an API key or personal access token from the tool's settings. Copy it for the next step. The credential belongs to Claude's account, so Claude's actions show up in the tool's audit log under Claude's name.

**4. Add the key as a connector**

Go to [**Organization settings > Claude Tag**](https://claude.ai/admin-settings/claude-tag). Under **Claude's access**, select the **Claude's connectors** tab and click **Add**. Then [add a connector](/docs/claude-tag/admins/add-connections#add-a-connection) for the tool and paste the key you created.

The first credential you add for a service from the **Claude's connectors** tab is on in every workspace and channel as soon as you save it. To give it narrower reach, see [where a new connector applies](/docs/claude-tag/admins/add-connections#add-a-connection) before you save the connector.

For the next tool, start again from **Add Claude to the tool as a member**. Claude keeps the one email address for every tool.
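
If you're connecting several tools, the ordering above can be sketched as a small checklist: create the email address once, then finish every step for one tool before moving to the next. The `next_action` function and the tool names are hypothetical; you would track progress yourself.

```python
from typing import Optional

# Steps 2 to 4 repeat for each tool; step 1 happens only once.
PER_TOOL_STEPS = (
    "Add Claude to the tool as a member",
    "Create an API key in Claude's account",
    "Add the key as a connector",
)


def next_action(email_created: bool, done: dict[str, set[str]]) -> Optional[str]:
    """Return the next unfinished step, or None when everything is done."""
    if not email_created:
        return "Create an email address for Claude"
    # Dicts keep insertion order, so tools are finished one at a time.
    for tool, finished in done.items():
        for step in PER_TOOL_STEPS:
            if step not in finished:
                return f"{tool}: {step}"
    return None


# Hypothetical progress: the tracker is partly done, the warehouse isn't started.
progress = {
    "issue tracker": {"Add Claude to the tool as a member"},
    "data warehouse": set(),
}
print(next_action(True, progress))
# issue tracker: Create an API key in Claude's account
```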

See [Give Claude access](/docs/claude-tag/admins/add-connections) for which services to connect first and what access to give each account, and the [per-service connection guides](/docs/claude-tag/admins/connections/overview) for the credential fields per tool.

## Verify your setup

**Where:** Slack, in a channel you added Claude to at launch or any other channel of the workspace you paired.

Run the first check after you launch, then the ones that match what you connected.

### Check that Claude responds

If you didn't select this channel at launch, add Claude to it. Then mention Claude:

```text wrap theme={null}
/invite @Claude
```

```text wrap theme={null}
@Claude summarize what this channel decided this week and list any open questions
```

**Passed when:** Claude replies in a thread under your message. The reply ends with a footer naming the model and a **Configure** link.

**If not:** a notice that starts "Claude isn't on in this channel yet" means you haven't finished [Launch Claude Tag](#launch-claude-tag). No reply at all means the channel isn't covered. Go to [`claude.ai/admin-settings/claude-tag`](https://claude.ai/admin-settings/claude-tag), check that the workspace appears on the **Channels** tab under **Claude's access**, then see [Nothing responds](/docs/claude-tag/admins/troubleshooting#nothing-responds).
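
The outcomes of this check map to a short decision. A minimal sketch, assuming you record what you saw in Slack by hand; `diagnose` and its parameters are hypothetical, and the fallback for outcomes this check doesn't describe is an assumption.

```python
from typing import Optional

NOT_LAUNCHED_PREFIX = "Claude isn't on in this channel yet"


def diagnose(reply: Optional[str], in_thread: bool, has_footer: bool) -> str:
    """Map what happened after the mention to a next step."""
    if reply is None:
        return "channel not covered: check the Channels tab"
    # Normalize a curly apostrophe in case the copied text contains one.
    if reply.replace("\u2019", "'").startswith(NOT_LAUNCHED_PREFIX):
        return "finish Launch Claude Tag"
    if in_thread and has_footer:
        return "passed"
    # Assumption: anything else goes to the troubleshooting page.
    return "see troubleshooting"


print(diagnose(None, False, False))
# channel not covered: check the Channels tab
```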

### Check a tool you connected

Run this check after you [connect a tool with Claude's own account](#create-accounts-for-claude%E2%80%99s-other-tools). In a new thread, ask what the channel can reach:

```text wrap theme={null}
@Claude what can you access from this channel?
```

Then ask one tool for something small that a read-only account can do. If you connected an issue tracker:

```text wrap theme={null}
@Claude pull the five most recent issues from our issue tracker and post them here
```

For a data warehouse, ask for a row count from one table. For a support tool, ask for the newest open tickets. For a document store, ask it to find a file by name.

**Passed when:** the first reply lists the tools you connected, the second comes back with data, and the request appears in that tool's audit log under Claude's account.

**If not:** when a tool is missing from the list, go to [`claude.ai/admin-settings/claude-tag`](https://claude.ai/admin-settings/claude-tag) and open the **Claude's connectors** tab under **Claude's access**. If the tool isn't there, [connect it again](/docs/claude-tag/admins/add-connections#add-a-connection). If it is, open its page and check that it applies to the channel you asked in. If Claude says "I can't reach…" in a thread you started before connecting the tool, Claude wasn't told about the new connector; start a fresh thread. For anything else, see [Access and connections](/docs/claude-tag/admins/troubleshooting#access-and-connections).
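
To confirm the audit log part of this check, you can filter the log for Claude's account. A minimal sketch, assuming the tool exports its audit log as CSV with `timestamp` (ISO 8601 with an offset), `actor`, and `action` columns. Those column names, the sample rows, and the function name are assumptions; real exports vary by tool.

```python
import csv
import io
from datetime import datetime, timezone

# The example address used for Claude's mailbox; replace it with yours.
CLAUDE_ACCOUNT = "claude@yourcompany.example.com"


def claude_entries_since(csv_text: str, since: datetime) -> list[dict[str, str]]:
    """Return rows by Claude's account at or after the given time."""
    rows = csv.DictReader(io.StringIO(csv_text))
    # Assumption: the export has "timestamp" and "actor" columns.
    return [
        row
        for row in rows
        if row["actor"].lower() == CLAUDE_ACCOUNT
        and datetime.fromisoformat(row["timestamp"]) >= since
    ]


# Made-up export for illustration only.
export = """timestamp,actor,action
2025-01-15T09:00:00+00:00,claude@yourcompany.example.com,login
2025-01-15T10:02:00+00:00,alex@yourcompany.example.com,issue.update
2025-01-15T10:05:00+00:00,claude@yourcompany.example.com,issue.list
"""

# The time you posted the test request in Slack.
asked_at = datetime(2025, 1, 15, 10, 0, tzinfo=timezone.utc)
print([row["action"] for row in claude_entries_since(export, asked_at)])
# ['issue.list']
```

Filtering by time keeps your own earlier sign-in as Claude, from when you created the API key, from passing the check.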

### Check GitHub

Run this check after you [connect GitHub](#connect-github). Ask about a repository you granted:

```text wrap theme={null}
@Claude list the open pull requests in your-org/your-repo and who each one is waiting on
```

**Passed when:** Claude lists the pull requests.

**If not:** see [GitHub doesn't work in this channel](/docs/claude-tag/admins/troubleshooting#github-doesn%E2%80%99t-work-in-this-channel).

For more tasks to hand Claude once the checks pass, see the [use case library](/docs/claude-tag/users/use-cases).

## After setup

After launch, you manage Claude Tag settings at [`claude.ai/admin-settings/claude-tag`](https://claude.ai/admin-settings/claude-tag). Organization-wide settings such as **Enable Claude Tag in Slack**, **Direct messages**, and **Model** sit at the top of the page. Below them, **Claude's access** organizes what Claude can reach into five tabs:

* **Bundles**: named sets of connectors, repositories, domains, plugins, and instructions that you add to more than one place. See [bundle](/docs/claude-tag/concepts/glossary#access-bundle) in the glossary.
* **Claude's connectors**: each service Claude connects to, its credentials, and where Claude may use each one
* **Personal connectors**: what Claude holds for review when it uses members' own connectors. See [Admin controls for personal connectors](/docs/claude-tag/concepts/personal-connectors#admin-controls-for-personal-connectors).
* **Skills and plugins**: the skills and plugins Claude uses anywhere in Slack
* **Channels**: the **Slack** entry, whose page holds the settings for every workspace and channel, followed by each connected workspace with its channel rules and channels

On the **Channels** tab, select **Slack** to change how Claude works everywhere, or select a workspace or channel to change it in that one place. A workspace or channel inherits what's set above it. Its own instructions and access add to what it inherits, and its own model replaces the inherited one.
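
These inheritance rules can be sketched as a merge from the broadest scope to the narrowest: instructions and access accumulate, and the nearest model setting wins. The `Scope` class and the model names are made up for illustration, not how Claude Tag stores settings.

```python
from dataclasses import dataclass, field
from typing import Optional


@dataclass
class Scope:
    # Hypothetical shape for Slack, a workspace, or a channel.
    name: str
    instructions: set[str] = field(default_factory=set)
    access: set[str] = field(default_factory=set)
    model: Optional[str] = None  # None means "inherit from above"


def effective_settings(chain: list[Scope]) -> Scope:
    """Merge scopes ordered broadest first: Slack, workspace, channel."""
    result = Scope(name=chain[-1].name)
    for scope in chain:
        # Instructions add up.
        result.instructions |= scope.instructions
        # Access adds up, so a narrower scope keeps what it inherits.
        result.access |= scope.access
        # A scope's own model replaces the inherited one.
        if scope.model is not None:
            result.model = scope.model
    return result


# Made-up scopes and model names.
slack = Scope("Slack", {"Be concise."}, {"issue tracker"}, "model-a")
workspace = Scope("Acme", access={"GitHub"})
channel = Scope("#data", {"Cite the table."}, {"data warehouse"}, "model-b")

merged = effective_settings([slack, workspace, channel])
print(merged.model)  # model-b
print(sorted(merged.access))  # ['GitHub', 'data warehouse', 'issue tracker']
```

Under these rules, access granted on the **Slack** page reaches every channel below it, so grant sensitive tools at the narrowest scope that needs them.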

| To do this | Go to | Learn more |
| :- | :- | :- |
| Change the model Claude replies with | **Model** at the top of the Claude Tag page to change the default everywhere, or **Model** on a workspace's or channel's page. | [Choose the model for a scope](/docs/claude-tag/admins/customize#choose-the-model-for-a-scope) |
| Give Claude standing instructions | **Slack instructions** on the **Slack** page for every channel, or **Channel instructions** on one channel's page for that channel only. | [Customize](/docs/claude-tag/admins/customize) |
| Connect a tool | **Add** on the **Claude's connectors** tab. | [Give Claude access](/docs/claude-tag/admins/add-connections) |
| Let Claude reach an API that has no credential | **Add > Domain** under **What's in it** on a bundle's page. | [Allow a host without a credential](/docs/claude-tag/admins/add-connections#allow-a-host-without-a-credential) |
| Let Claude open pages on a site, in an Anthropic-hosted environment | **Environment** on the **Advanced** tab of the **Slack** page or a workspace's or channel's page. | [Broad web access through the environment](/docs/claude-tag/admins/add-connections#broad-web-access-through-the-environment) |
| Grant more repositories | The **GitHub** page, which you open from the **Claude's connectors** tab. | [Configure GitHub access](/docs/claude-tag/admins/configure-github) |
| Give one channel more than the default | The channel's page, from the **Channels** tab: **Add** under **Claude's access**, then pick what to add, such as **Connector**, **Domain**, or **Bundle**. | [Configure per-channel access](/docs/claude-tag/admins/attach-to-scope) |
| Limit where Claude works or who can use it | | [Restrict where Claude operates](/docs/claude-tag/admins/restrict-access) |
| Require review of personal connector results | On the Enterprise plan, the **Personal connectors** tab under **Claude's access**. | [Admin controls for personal connectors](/docs/claude-tag/concepts/personal-connectors#admin-controls-for-personal-connectors) |
| Pair another workspace, or disconnect one | **Connected workspaces** on the **Slack** page. Disconnecting permanently deletes the workspace's Claude data. See [Data lifecycle and deletion](/docs/claude-tag/concepts/data-lifecycle). | [Manage workspaces](/docs/claude-tag/admins/workspaces) |
| Change the spend limit | [`claude.ai/admin-settings/usage/claude-tag`](https://claude.ai/admin-settings/usage/claude-tag). | [Set a spend limit](/docs/claude-tag/admins/set-spend-limit) |
| Turn Claude Tag off | The **Enable Claude Tag in Slack** switch at the top of the Claude Tag page. It also turns off direct messages. | [Turn Claude Tag on or off](/docs/claude-tag/admins/workspaces#turn-claude-tag-on-or-off-and-set-the-version-for-a-scope) |
| Bring in the first users | | [Getting started for users](/docs/claude-tag/users/getting-started) |

## Common setup issues

[Setup errors](/docs/claude-tag/admins/troubleshooting#setup-errors) on the troubleshooting page lists every message setup can show instead of the next step, each matched to its fix.

## Related resources

* [How Claude Tag works](/docs/claude-tag/concepts/how-it-works): what happens between a mention and a reply
* [How agent identity works](/docs/claude-tag/concepts/agent-identity): why Claude gets its own accounts, and what that means for audit logs and access
* [Configure per-channel access](/docs/claude-tag/admins/attach-to-scope#how-scopes-inherit): how Slack, workspaces, and channels inherit bundles
* [Claude Tag settings map](/docs/claude-tag/concepts/settings-map): every setting, and whether admins, channel members, or users control it
* [Glossary](/docs/claude-tag/concepts/glossary): bundle, scope, session, and the other terms on this page
* [Network requirements](/docs/claude-tag/admins/network-requirements): what your services must allowlist so Claude can reach them
* [Claude Tag in production at Anthropic](https://claude.com/blog/ai-ci-cd-on-call): how Anthropic runs Claude Tag as its first responder for CI/CD failures
* [Claude Tag admin guide on Claude Academy](https://academy.claude.com/tutorials/claude-tag-admin-guide): a tutorial that covers what comes after launch, including access, spend, and a phased rollout