# Set up a skills repository Claude can update
Source: https://claude.com/docs/claude-tag/admins/skills-repo

Put your org's Claude Tag skills in a git repository with auto-sync, grant Claude write access, and Claude can open pull requests to improve its own skills from what it learns in channels.

A **skill** is a set of instructions that teaches Claude how to use a specific tool or follow a specific process (for example, which Datadog endpoints answer which questions, or your org's incident-response runbook). Claude Tag uses the same [skills format as Claude Code](https://code.claude.com/docs/en/skills). A **plugin** bundles one or more skills together.

You can upload skills one at a time in the console, but when they live in a git repository, Claude can open pull requests that improve them based on what it learns in your channels. You review each PR; once it's merged, new threads in every covered channel pick up the update.

## Set up the skills repository

**1. Create the repository**

Create a private or internal GitHub repository, laid out as a [Claude Code plugin marketplace](https://code.claude.com/docs/en/plugin-marketplaces): a `.claude-plugin/marketplace.json` file at the root that lists each plugin, and one folder per plugin. Each plugin bundles one or more skills. You can't select a public repository when you register the marketplace, so fork it into a private one first.
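
As a starting point, here is a minimal sketch that writes a one-plugin marketplace to disk. The names `acme-skills`, `Acme Platform Team`, `observability`, `datadog-queries`, and `scaffold_marketplace` are hypothetical. The JSON and frontmatter fields are assumed from the Claude Code formats, so check them against the linked marketplace docs before you commit.

```python
import json
import tempfile
from pathlib import Path


def scaffold_marketplace(root: Path) -> list[str]:
    """Write a one-plugin marketplace under root and return the relative paths created."""
    # Assumption: field names follow the Claude Code marketplace format.
    # All values below are hypothetical placeholders.
    marketplace = {
        "name": "acme-skills",
        "owner": {"name": "Acme Platform Team"},
        "plugins": [
            {
                "name": "observability",
                "source": "./observability",  # this plugin's folder in the repo
                "description": "Skills for monitoring tools",
            }
        ],
    }
    manifest = {"name": "observability", "description": "Skills for monitoring tools"}
    skill = (
        "---\n"
        "name: datadog-queries\n"
        "description: Which Datadog endpoints answer which questions\n"
        "---\n\n"
        "Describe the query patterns your team relies on here.\n"
    )
    files = {
        ".claude-plugin/marketplace.json": json.dumps(marketplace, indent=2) + "\n",
        "observability/.claude-plugin/plugin.json": json.dumps(manifest, indent=2) + "\n",
        "observability/skills/datadog-queries/SKILL.md": skill,
    }
    for relative, content in files.items():
        path = root / relative
        path.parent.mkdir(parents=True, exist_ok=True)
        path.write_text(content, encoding="utf-8")
    return sorted(files)


# Try it in a throwaway directory; pass your clone's path to use it for real.
with tempfile.TemporaryDirectory() as tmp:
    for created in scaffold_marketplace(Path(tmp)):
        print(created)
```

To add a second plugin, give it its own folder and add a matching entry to `plugins` in `marketplace.json`.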

**2. Register the repository as a plugin marketplace**

For a github.com repository, the GitHub connector must be enabled for your organization. In [**Organization settings > Plugins & skills**](https://claude.ai/admin-settings/skills?tab=inventory), click **Add** and choose **Sync from GitHub**. If your organization settings list **Policy** as its own page, open **Plugins** instead, click **Add plugins**, and choose **Sync from GitHub**. Select the repository, make sure **Sync automatically** is on, and click **Create**.

When you click **Create**, and on every sync after that, the whole repository downloads as one archive by default. The archive can't be larger than 512 MiB. A repository whose archive is over that size, such as a large monorepo, is rejected even when the plugins in it are small.

If the archive is too large when you click **Create**, the dialog says the repository can't be used as a plugin marketplace, and the message beneath it starts with `Download too large`. Move the plugins to a smaller dedicated repository, or [upload the plugin as a zip file](#upload-a-plugin-as-a-zip-file) instead.

**3. Grant Claude write access to the repository**

At [`claude.ai/admin-settings/claude-tag`](https://claude.ai/admin-settings/claude-tag), open a [bundle](/docs/claude-tag/admins/add-connections) on the **Bundles** tab under **Claude's access**. In its **What's in it** section, select **Add**, then **Repository**, and pick the repository. The Claude GitHub App must already be linked to your GitHub organization; see [Configure GitHub access](/docs/claude-tag/admins/configure-github).

**4. Add the plugins to the bundle**

On the same bundle's page, select **Add**, then **Plugin**, and pick each plugin from your new marketplace. A plugin isn't in the bundle until you add it, and the bundle's plugins apply wherever the bundle applies; see [Choose where a bundle applies](/docs/claude-tag/admins/attach-to-scope#attach-the-bundle) and [Attach plugins](/docs/claude-tag/admins/add-connections#attach-plugins).

**You'll see:** the repository and the plugins appear in the bundle's **What's in it** table, with **Repository** or **Plugin** as each row's type.

## How updates propagate

Once the repository is set up, Claude can propose changes and they reach channels automatically after you merge:

| Stage | What happens |
| :- | :- |
| Claude works in a channel | Uses the skills currently attached to that scope |
| Claude proposes an update | Opens a pull request against the skills repository, under the Claude GitHub App identity, linked back to the thread that prompted it |
| You review and merge | The PR is yours to approve, edit, or close, like any contributor's |
| The marketplace syncs | On push to the default branch, the updated plugin syncs to your organization automatically |
| New threads pick it up | The next thread in any covered channel uses the updated skill |

Claude opens the PR, and you merge it. To require a person's approval before a change reaches the default branch, see [Require a second approval on Claude's pull requests](/docs/claude-tag/admins/configure-github#require-a-second-approval-on-claude%E2%80%99s-pull-requests).
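
Because a merge syncs automatically, it can help to confirm that a PR leaves the marketplace intact before you approve it. The sketch below is one possible check, not a built-in feature. It assumes each `plugins` entry has `name` and `source` fields and that each plugin keeps its skills at `skills/<name>/SKILL.md`; `marketplace_problems` and the `missing` plugin are hypothetical.

```python
import json
import tempfile
from pathlib import Path


def marketplace_problems(root: Path) -> list[str]:
    """List marketplace entries whose folder, manifest, or skills are missing."""
    catalog_path = root / ".claude-plugin" / "marketplace.json"
    catalog = json.loads(catalog_path.read_text(encoding="utf-8"))
    problems = []
    for entry in catalog["plugins"]:
        name, source = entry["name"], entry["source"]
        # Assumption: only string sources are folders in this repo; skip the rest.
        if not isinstance(source, str):
            continue
        plugin_dir = root / source
        if not plugin_dir.is_dir():
            problems.append(f"{name}: folder {source} not found")
            continue
        if not (plugin_dir / ".claude-plugin" / "plugin.json").is_file():
            problems.append(f"{name}: no .claude-plugin/plugin.json")
        if not any(plugin_dir.glob("skills/*/SKILL.md")):
            problems.append(f"{name}: no skills/<name>/SKILL.md")
    return problems


# Demo: a marketplace that lists a hypothetical plugin with no folder.
with tempfile.TemporaryDirectory() as tmp:
    demo = Path(tmp)
    (demo / ".claude-plugin").mkdir()
    (demo / ".claude-plugin" / "marketplace.json").write_text(
        json.dumps({"plugins": [{"name": "missing", "source": "./missing"}]}),
        encoding="utf-8",
    )
    print(marketplace_problems(demo))
```

A check like this covers structure only. Whether the skill's instructions are correct is still the reviewer's call.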

## Prompt Claude to propose updates

Claude won't open skill PRs unprompted. Ask in the channel when something it learned should stick:

```text
@Claude that worked. Open a PR to the skills repo so the Datadog skill includes that query pattern.
```

Or set a routine that sweeps a channel's corrections into proposed updates:

```text
@Claude every Friday, review what you got wrong in this channel this week and open one PR to the skills repo with the fixes.
```

## Why a repository instead of uploading skills

You can upload individual skills in the console without a repository, but a repository is worth the setup for three reasons: Claude can propose changes to it, every change goes through version control and code review, and you can attach the same skills to multiple bundles without uploading them again.

## Upload a plugin as a zip file

To upload a plugin instead of syncing a repository, open [**Organization settings > Plugins & skills**](https://claude.ai/admin-settings/skills?tab=inventory), click **Add**, and choose **Upload a plugin**. If your organization settings list **Policy** as its own page, open **Plugins** instead, click **Add plugins**, and choose **Upload a file**. Upload a `.zip` or `.plugin` archive of up to 200 MB. The archive must be a [Claude Code plugin](https://code.claude.com/docs/en/plugins), laid out in one of these ways:

* A `.claude-plugin/plugin.json` manifest at the archive root, with each skill in its own folder at `skills/<name>/SKILL.md`
* The same layout inside a single top-level folder
* For a single skill, a `SKILL.md` at the top level whose frontmatter declares the plugin's components
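
A minimal sketch of building the first layout, with the manifest at the archive root, might look like this. It assumes 200 MB means 200,000,000 bytes (the stricter reading); `package_plugin` and the demo names are hypothetical.

```python
import tempfile
import zipfile
from pathlib import Path

UPLOAD_LIMIT_BYTES = 200 * 1000 * 1000  # assumption: decimal megabytes


def package_plugin(plugin_dir: Path, out: Path) -> Path:
    """Zip plugin_dir so that .claude-plugin/plugin.json lands at the archive root."""
    if not (plugin_dir / ".claude-plugin" / "plugin.json").is_file():
        raise FileNotFoundError("missing .claude-plugin/plugin.json")
    with zipfile.ZipFile(
        out, "w", zipfile.ZIP_DEFLATED, strict_timestamps=False
    ) as archive:
        for path in sorted(plugin_dir.rglob("*")):
            relative = path.relative_to(plugin_dir)
            # Skip folders, git metadata, and the output file itself.
            if not path.is_file() or ".git" in relative.parts:
                continue
            if path.resolve() == out.resolve():
                continue
            # Names relative to plugin_dir keep the plugin at the archive root.
            archive.write(path, relative.as_posix())
    if out.stat().st_size > UPLOAD_LIMIT_BYTES:
        raise ValueError("archive is larger than 200 MB")
    return out


# Demo with a hypothetical one-skill plugin.
with tempfile.TemporaryDirectory() as tmp:
    plugin = Path(tmp) / "observability"
    (plugin / ".claude-plugin").mkdir(parents=True)
    (plugin / ".claude-plugin" / "plugin.json").write_text(
        '{"name": "observability"}', encoding="utf-8"
    )
    (plugin / "skills" / "runbook").mkdir(parents=True)
    (plugin / "skills" / "runbook" / "SKILL.md").write_text("...", encoding="utf-8")
    with zipfile.ZipFile(package_plugin(plugin, Path(tmp) / "plugin.zip")) as built:
        print(built.namelist())
```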

An archive is rejected at upload if it has more than one `.claude-plugin/plugin.json`, or if its `.claude-plugin/plugin.json` isn't at the archive root or inside a single top-level folder. After upload, the plugin is in your organization's catalog but not attached anywhere. To make it available in channels, add it to a bundle with **Add**, then **Plugin**, on the bundle's page, or add it for all of Slack from the **Skills and plugins** tab under **Claude's access**; see [Attach plugins](/docs/claude-tag/admins/add-connections#attach-plugins).
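
The rejection rules above can be approximated locally before you upload. This sketch assumes that "a single top-level folder" means nothing else sits at the archive root, and it doesn't read `SKILL.md` frontmatter. `layout_problem` is a hypothetical helper, not the check the upload itself runs.

```python
import io
import zipfile
from typing import Optional

MANIFEST = ".claude-plugin/plugin.json"


def layout_problem(names: list[str]) -> Optional[str]:
    """Return why a list of archive entry names looks invalid, or None if it looks fine."""
    manifests = [n for n in names if n == MANIFEST or n.endswith("/" + MANIFEST)]
    if len(manifests) > 1:
        return "more than one plugin.json"
    if not manifests:
        # Single-skill layout: only checks that SKILL.md is at the top level.
        return None if "SKILL.md" in names else "no plugin.json and no top-level SKILL.md"
    if manifests[0] == MANIFEST:
        return None  # manifest at the archive root
    folder = manifests[0][: -len(MANIFEST)].rstrip("/")
    # Assumption: the wrapping folder must be the only top-level entry.
    top_level = {n.split("/", 1)[0] for n in names}
    if "/" in folder or top_level != {folder}:
        return "plugin.json is not at the root or inside a single top-level folder"
    return None


# Demo: an in-memory archive whose manifest is nested two folders deep.
buffer = io.BytesIO()
with zipfile.ZipFile(buffer, "w") as archive:
    archive.writestr("outer/inner/" + MANIFEST, "{}")
with zipfile.ZipFile(buffer) as archive:
    print(layout_problem(archive.namelist()))
```

For a file on disk, pass `zipfile.ZipFile(path).namelist()` to the same function.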

## Repository context files and MCP servers

A granted repository's `CLAUDE.md` and `.claude/rules/*.md` files use the same format as in Claude Code and load when Claude clones the repository; see [What loads from a repository](/docs/claude-tag/admins/configure-github#what-loads-from-a-repository) and the [Claude Code memory docs](https://code.claude.com/docs/en/memory). A repository's `.mcp.json` is not loaded. To give Claude an MCP server, do one of the following:

* [Add it as a connector](/docs/claude-tag/admins/connections/custom#add-a-custom-mcp-server)
* Put the `.mcp.json` in the plugin's root folder, next to the `.claude-plugin/` folder that holds `plugin.json`. Attach the plugin, then [add the credential the server needs](/docs/claude-tag/admins/connections/custom#connect-an-mcp-server-with-a-plugin-and-a-credential)

The [Claude Code plugin docs](https://code.claude.com/docs/en/plugins) cover the `.mcp.json` format.
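
For the plugin route, a minimal sketch of where the file goes and what it might contain follows. The server name `internal-tools`, its URL, and `add_mcp_server` are hypothetical, and the `mcpServers`, `type`, and `url` keys are assumed from the Claude Code format, so confirm them in the plugin docs.

```python
import json
import tempfile
from pathlib import Path


def add_mcp_server(plugin_dir: Path, name: str, url: str) -> Path:
    """Add or replace a remote MCP server entry in the plugin's .mcp.json."""
    if not (plugin_dir / ".claude-plugin" / "plugin.json").is_file():
        raise FileNotFoundError("not a plugin folder")
    # The file sits at the plugin root, beside the .claude-plugin folder.
    config_path = plugin_dir / ".mcp.json"
    config = {}
    if config_path.is_file():
        config = json.loads(config_path.read_text(encoding="utf-8"))
    # Assumption: these keys follow the Claude Code .mcp.json format.
    config.setdefault("mcpServers", {})[name] = {"type": "http", "url": url}
    config_path.write_text(json.dumps(config, indent=2) + "\n", encoding="utf-8")
    return config_path


# Demo with a hypothetical server name and placeholder URL.
with tempfile.TemporaryDirectory() as tmp:
    plugin = Path(tmp)
    (plugin / ".claude-plugin").mkdir()
    (plugin / ".claude-plugin" / "plugin.json").write_text("{}", encoding="utf-8")
    written = add_mcp_server(plugin, "internal-tools", "https://mcp.example.com/mcp")
    print(written.read_text(encoding="utf-8"))
```

The sketch writes no secret to the file, since the credential is added separately and the repository is shared with everyone who can read it.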

## What belongs in the repository

| Put in the skills repo | Put in channel memory instead |
| :- | :- |
| How to call a specific API correctly | This channel's preferred output format |
| A runbook that any team would reuse | A one-off decision this channel made |
| Tool-specific gotchas (auth headers, pagination, rate limits) | Who owns what in this team |

Skills in the repository reach every channel under the scope they're attached to, so keep anything specific to one channel in that channel's memory.

## Related resources

* [Attach plugins](/docs/claude-tag/admins/add-connections#attach-plugins): how plugins and skills load into a scope
* [Configure GitHub access](/docs/claude-tag/admins/configure-github): granting Claude write access to a repository
* [What Claude Tag remembers](/docs/claude-tag/users/memory): when channel memory is the right place instead