# Troubleshoot Claude Tag setup
Source: https://claude.com/docs/claude-tag/admins/troubleshooting

Error messages from Claude Tag setup and what fixes each. Covers permission mismatches, GitHub access gaps, session start failures, and account errors.

This page covers errors you might hit setting up and administering Claude Tag: Slack app permissions, guest and shared channels, console errors, channels and threads where nothing responds, access and connections, and session starts.

> [!NOTE]
>
> For problems people can resolve on their own in a channel, like a missing reply or a thread that lost its work, see [Troubleshoot Claude Tag in channels and DMs](/docs/claude-tag/users/troubleshooting).

If someone reports that Claude can't reach a service you connected, check two things before anything else:

* The connector applies to that channel. To check, go to [`claude.ai/admin-settings/claude-tag`](https://claude.ai/admin-settings/claude-tag), open the **Channels** tab under **Claude's access**, and select the channel (or its workspace, if the channel isn't listed). The page's **Claude's access** table includes access [inherited from wider scopes](/docs/claude-tag/admins/attach-to-scope#how-scopes-inherit), and its **Inheritance** column names where each bundle, and each item outside a bundle, comes from. If the connector isn't there, add it to the channel, its workspace, or a [bundle that applies there](/docs/claude-tag/admins/attach-to-scope#attach-the-bundle).
* The test ran in a new thread. An existing thread isn't told about a connector added after it started, though the connector still works there if the request names the service.
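
The two checks can be sketched as a small decision function. This is a minimal model, not a Claude Tag API: the `Scope` class, the function names, and the `eng-tools` bundle are hypothetical. A channel's access includes access inherited from wider scopes, so the sketch checks the channel, its workspace, and the Slack page.

```python
from dataclasses import dataclass, field
from datetime import datetime
from typing import Optional


@dataclass
class Scope:
    """Hypothetical stand-in for a channel, workspace, or Slack page."""
    name: str
    connectors: set[str] = field(default_factory=set)
    bundles: dict[str, set[str]] = field(default_factory=dict)  # bundle -> connectors


def find_source(connector: str, scopes: list[Scope]) -> Optional[str]:
    """Return the first scope (narrowest first) that supplies the connector."""
    # A channel's access includes access inherited from wider scopes.
    for scope in scopes:
        if connector in scope.connectors:
            return scope.name
        for bundle, items in scope.bundles.items():
            if connector in items:
                return f"{scope.name} (bundle {bundle})"
    return None


def diagnose(connector: str, scopes: list[Scope],
             added_at: datetime, thread_started_at: datetime) -> str:
    """Apply the two checks in order and return the next step."""
    if find_source(connector, scopes) is None:
        return "add the connector to the channel, its workspace, or a bundle"
    if thread_started_at < added_at:
        return "name the service in the request, or start a new thread"
    return "both checks pass"


# Hypothetical setup: the workspace supplies GitHub through a bundle.
chain = [
    Scope("channel"),
    Scope("workspace", bundles={"eng-tools": {"github"}}),
    Scope("Slack"),
]
print(find_source("github", chain))  # workspace (bundle eng-tools)
```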

## Setup errors

Each row lists what you expected to see while running [setup](/docs/claude-tag/admins/setup-overview), what appeared instead, and what to do.

| You expected | But got | Do this |
| :- | :- | :- |
| The setup page at [`claude.ai/admin-settings/claude-tag`](https://claude.ai/admin-settings/claude-tag) | A page titled **Set up Claude Tag** with **View setup guide** and **Go to chat** buttons | Your signed-in account can't run setup, and **View setup guide** leads back to this guide. On a personal account (Free, Pro, Max, or Ultra), [start a Team or Enterprise plan](https://claude.com/pricing) first. In a Team or Enterprise organization, ask an Owner to run setup. When the page shows a workspace switcher, your account also belongs to another Team or Enterprise organization; switch to it and retry. |
| A pairing code from `@Claude connect` | "Only Slack workspace admins (or Enterprise Grid org admins) can link this workspace to a Claude organization…" | The person who sent `@Claude connect` isn't a Slack workspace admin or Grid org admin. See [Only Slack workspace admins or Grid org admins can link this workspace](#only-slack-workspace-admins-or-grid-org-admins-can-link-this-workspace). |
| A pairing code | "…installation is out of date" | A Slack admin approves the update or reinstalls the app, then sends `@Claude connect` again. See [This workspace's Claude app installation is out of date](#this-workspace%E2%80%99s-claude-app-installation-is-out-of-date). |
| A pairing code | A message about guests, or about the channel being shared across workspaces | Send `@Claude connect` again in a channel with no guests that belongs to a single workspace. Match the exact message in [Guest and shared channels](#guest-and-shared-channels) for the fix that fits it. |
| The console to accept your pairing code | "Claim code is invalid, expired, or already used" | Codes are single-use and last 15 minutes. Send `@Claude connect` again and paste the fresh code right away. See [Claim code is invalid, expired, or already used](#claim-code-invalid). |
| The console to accept your pairing code | "Already connected to a different organization" | The workspace is paired to another Claude organization, often a trial org. See [Already connected to a different organization](#already-connected-to-a-different-organization). |
| Your Claude account to connect after you select **Connect Claude account** | The browser page refuses the connection, and Claude DMs you "This workspace is connected to a different Claude organization" | The Claude account belongs to a different organization than the one the workspace is paired with. Connect an account from that organization; if the browser is signed in to another Claude account, sign out at claude.ai first. See [This workspace is connected to a different Claude organization](#this-workspace-is-connected-to-a-different-claude-organization). |
| The spend limit picker on the **Launch Claude Tag** step | A **Buy usage credits** step | Your organization pays by card in US dollars and has no credits loaded. Load credits, or select **Skip** to continue without; nothing runs in channels until the balance is funded. Invoiced organizations and those billing in other currencies see the spend limit picker regardless of balance. |
| **Launch Claude Tag** to finish | "Couldn't turn on personal connectors in channels. Try again." | Launch didn't finish. Click **Launch Claude Tag** again. |
| Claude to join the channels you selected on the **Launch Claude Tag** step | "Couldn't add Claude to some channels. Add Claude from Slack instead." | Claude Tag is on, but Claude didn't join every channel you selected. Run `/invite @Claude` in each channel it's missing from. |
| A reply from Claude while you're still in setup | A notice that starts "Claude isn't on in this channel yet." | Claude Tag isn't turned on until you finish [Launch Claude Tag](/docs/claude-tag/admins/setup-overview#launch-claude-tag). Finish setup, then mention `@Claude` again. A channel that's turned off after launch gets a different notice; see [Claude is disabled in this channel](#claude-is-disabled-in-this-channel). |
| A connected tool to work in your test | "I can't reach…" | Claude isn't told about a connector added after the thread started. Ask it to use the service by name, or start a fresh thread. |
| Claude to respond in Slack | "Claude Tag has been turned off for your Claude organization…" | The **Enable Claude Tag in Slack** switch is off. An Owner turns it on at [`claude.ai/admin-settings/claude-tag`](https://claude.ai/admin-settings/claude-tag). See [the troubleshooting entry](#claude-tag-is-turned-off-for-your-organization). |
| Claude to respond in Slack | "Claude Tag is unavailable because Routines aren't enabled for your organization…" | If the **Scheduled tasks** switch is off at [**Organization settings > Capabilities**](https://claude.ai/admin-settings/capabilities#claude-code-routines), an admin turns it on, and anyone can then mention `@Claude` again. Otherwise, contact your account team. See [the troubleshooting entry](#claude-tag-is-unavailable-because-routines-are-not-enabled). |
| Claude to respond in Slack | "Claude in Slack is not available for your organization" or "Claude isn't available for organizations with restricted compliance settings." | The paired Claude organization has a restricted compliance configuration, such as Zero Data Retention (ZDR), that Claude Tag can't run under. No setting lifts the restriction; contact your account team. See [the troubleshooting entry](#restricted-compliance-settings-block-claude-tag). |
| The **Slack** page or a workspace or channel page to load | "Couldn't load Slack scopes. Reload the page to try again." | Reload the page. See [Couldn't load Slack scopes](#couldn%E2%80%99t-load-slack-scopes). |
| A reply in your test channel | "Couldn't check this channel just now" | Mention `@Claude` again. See [Couldn't check this channel just now](#couldn%E2%80%99t-check-this-channel-just-now). |
| A reply in your test channel | "Something went wrong starting a session" | Retry first. If it persists, see [the session-start entries](#something-went-wrong-starting-a-session). |

## Slack app permissions

Most errors in this section appear when Claude needs a Slack permission that wasn't part of the app when your workspace approved it. For those, the fix is a Slack workspace admin re-approving the Claude app from [Claude for Slack](https://claude.com/claude-for-slack), which grants the current permission set. Nothing else changes, and existing settings carry over.

### This workspace's Claude app installation is out of date

**What you see**

Claude replies to `@Claude connect`:

> This workspace's Claude app installation is out of date — it hasn't granted the \[permission name] permission(s). I can't create a link code until a Slack admin reinstalls the Claude app or approves its updated permissions. Once that's done, ask me to link again.

On Enterprise Grid the message names "this Slack organization's Claude app installation" and asks a Slack organization admin to reinstall the org-wide app. The org-wide reinstall works from inside one of the Grid's workspaces with **Install to entire organization**, following the steps in [Claude is silent everywhere on Enterprise Grid](#claude-is-silent-everywhere-on-enterprise-grid).

Sometimes the reply issues a code anyway, with a footnote that the install "is out of date". The reinstall steps below clear the footnote too.

**What it means**

Claude needs a Slack permission that wasn't part of the app when your workspace approved it, so your workspace never granted it. Outside the footnote case, Claude can't issue a link code until the updated permission set is approved.

**How to resolve**

A Slack workspace admin runs these three steps:

1. Click the **reinstalls the Claude app** link in the reply, or open [Claude for Slack](https://claude.com/claude-for-slack) and click **Add to Slack**. Don't uninstall first; this installs over the existing app, so your settings carry over.
2. Approve the consent screen Slack shows; it lists each permission being added. If Slack shows **Unapproved permissions requested** instead of completing, see [Unapproved permissions requested](#unapproved-permissions-requested).
3. Run `@Claude connect` again. If the reinstall worked, the reply contains a pairing code (the link code the original message said it couldn't create) instead of this message.

Send that pairing code to whoever runs Claude setup in the console; it expires after 15 minutes. Slack's **Manage apps** page lists the permissions the app requests, not the permissions your workspace has granted, so seeing the missing permission listed there doesn't mean it's approved. The grant happens on the consent screen. For the app's permissions in one place, see [What the Claude Slack app can access](/docs/claude-tag/admins/for-slack-admins).
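
The gap between requested and granted permissions is a set difference. The sketch below illustrates it with two permission names from this page; the function name and the contents of both sets are hypothetical, not the app's real permission list.

```python
def missing_grants(requested: set[str], granted: set[str]) -> list[str]:
    """Return permissions the app asks for that the workspace hasn't approved."""
    return sorted(requested - granted)


# Hypothetical values for illustration only.
requested = {"channels:join", "users:read"}  # what Manage apps lists
granted = {"channels:join"}                  # what the consent screen approved earlier

print(missing_grants(requested, granted))  # ['users:read']
```

In this model, `users:read` appears in **Manage apps** yet is still missing; approving the updated permissions, on the consent screen or under **App requests**, moves it into the granted set.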

### Unapproved permissions requested

**What you see**

**Unapproved permissions requested** is a message from Slack, not a Claude reply. It appears in either of two places:

* On the consent screen after **Add to Slack**, including for a workspace admin who approved the app before
* As the pending status on the Claude entry under **Settings & administration** → **Manage apps** → **App requests**, in workspaces that require admin approval for apps

**What it means**

The permissions the Claude app requests have changed since your workspace approved it, and Slack requires a fresh approval for the additions. The consent screen lists each permission being added, so you can review exactly what you're granting before approving; approval applies only to the Claude app already installed in your workspace.

**How to resolve**

A Slack workspace admin approves the Claude app's updated permissions in either place:

* In Slack, go to **Settings & administration** → **Manage apps** → **App requests** and approve the Claude request.
* Open [Claude for Slack](https://claude.com/claude-for-slack), click **Add to Slack**, and approve the consent screen.

Both paths grant the same permissions, and neither requires uninstalling first.

If the approval worked, `@Claude connect` returns a pairing code without mentioning the installation again.

### Only Slack workspace admins or Grid org admins can link this workspace

**What you see**

Claude replies to `@Claude connect`:

> Only Slack workspace admins (or Enterprise Grid org admins) can link this workspace to a Claude organization. Please ask a workspace admin to mention me with `@Claude connect`.

**What it means**

Slack reports that the person who ran `@Claude connect` doesn't hold the workspace admin role, so no pairing code was issued. The Claude Owner role doesn't satisfy the check; it's the Slack-side role that matters.

**How to resolve**

Have a Slack workspace admin run `@Claude connect` instead. On Enterprise Grid, a Grid organization admin works too. If the fix worked, their reply contains a pairing code.

### Missing the required Slack permission (users:read)

**What you see**

Claude replies in the channel:

> Claude can't check this channel for guests because it's missing the required Slack permission (users:read). A workspace admin needs to reinstall Claude to grant it.

If the failure happens while Claude is posting a message rather than replying, there's no fixed message; Claude describes the problem in its own words, and the underlying error it relays reads "message not delivered: Claude can't check this channel for guests because the Slack app is missing a permission (users:read); a workspace admin must reinstall Claude to grant it."

**What it means**

The **How should Claude work in channels with guests** setting is set to **Restrict** or **Channel only** for this channel's [scope](/docs/claude-tag/concepts/glossary#scope), so Claude checks the channel for guests before replying, and this install predates the `users:read` permission that check needs.

**How to resolve**

Re-approve the app from [Claude for Slack](https://claude.com/claude-for-slack). Don't uninstall first; the re-approval installs over the existing app. If the fix worked, a mention in the affected channel gets a reply instead of the permission message.
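
The dependency on `users:read` can be sketched as follows. The `guest` flag, the function names, and the return strings are hypothetical.

```python
def is_guest(user: dict) -> bool:
    """Read the hypothetical guest flag."""
    return bool(user.get("guest"))


def guest_check(policy: str, granted_scopes: set[str], members: list[dict]) -> str:
    """Model when the guest check runs and what blocks it."""
    if policy not in {"Restrict", "Channel only"}:
        return "check skipped"  # Full access doesn't run the check
    if "users:read" not in granted_scopes:
        return "missing users:read"  # the check needs this permission
    return "guests present" if any(is_guest(m) for m in members) else "no guests"


members = [{"guest": False}, {"guest": True}]
print(guest_check("Restrict", {"channels:join"}, members))  # missing users:read
print(guest_check("Restrict", {"users:read"}, members))     # guests present
```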

### The audit log shows Claude joining channels no one invited it to

**What you see**

Slack's audit log shows Claude joining a channel with no inviter recorded, and no one in the workspace remembers adding it.

**What it means**

Claude joined the channel through one of these paths:

* A member selected **Add to channel** on a channel Claude suggested in a direct message. Claude's welcome message, the introduction it posts when a member first opens a direct message with it, suggests a few public channels, each with an **Add to channel** button.
* A member selected **Approve and post** on a message Claude drafted in a direct message for a public channel it wasn't a member of. When the member approves, Claude posts the message in the channel the member named and joins it. [What Claude can do in other channels](/docs/claude-tag/concepts/how-it-works#what-claude-can-do-in-other-channels) covers the flow.
* The channel's name matches an [auto-join channel pattern](/docs/claude-tag/admins/restrict-access#block-or-auto-join-channels-by-name) an admin set, and Claude joined the public channel.

On each of these paths, Claude performs the join with its own `channels:join` permission, so Slack's audit log attributes the join to the Claude app and shows no inviter; a member's button selection isn't visible in Slack's log. Outside these paths, Claude doesn't join a channel unprompted. [What the Claude Slack app can access](/docs/claude-tag/admins/for-slack-admins) covers how members add it.

**How to resolve**

Nothing is misconfigured.

* If an auto-join pattern brought Claude in, review the auto-join patterns on the **Advanced** tab of the workspace's page or of the **Slack** page.
* If Claude shouldn't be in the channel, remove it with `/remove @Claude`, or [turn the scope's **Enable Claude Tag in this channel** switch off](/docs/claude-tag/admins/restrict-access#quiet-or-remove-claude-tag) so it stops responding there even if it's added again.
* If the **Slack** page has a single [**Respond in channels** switch](/docs/claude-tag/admins/workspaces#turn-claude-tag-on-or-off-on-the-team-plan) instead of per-channel switches, remove Claude and add a [blocked channel pattern](/docs/claude-tag/admins/restrict-access#block-or-auto-join-channels-by-name) for the channel's name.
* If you want every join in the audit log attributed to a person, ask members to add Claude with `/invite @Claude` rather than the buttons; Slack records an invite as the inviting member's action.
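
When reviewing patterns, it can help to test them against channel names. Patterns are lowercase, with `*` matching any run of characters and `?` matching exactly one, and a blocked pattern takes priority over an auto-join pattern that matches the same channel. The function names, patterns, and channel names are hypothetical.

```python
from fnmatch import fnmatchcase


def matching(channel: str, patterns: list[str]) -> list[str]:
    """Return the patterns that match the channel name."""
    # Patterns are lowercase: * matches any run of characters, ? matches exactly one.
    return [p for p in patterns if fnmatchcase(channel, p)]


def would_auto_join(channel: str, is_public: bool,
                    auto_join: list[str], blocked: list[str]) -> bool:
    """Auto-join covers public channels; a blocked pattern takes priority."""
    if not is_public or matching(channel, blocked):
        return False
    return bool(matching(channel, auto_join))


# Hypothetical patterns and channel names.
auto_join = ["eng-*"]
blocked = ["eng-hiring"]
print(would_auto_join("eng-releases", True, auto_join, blocked))  # True
print(would_auto_join("eng-hiring", True, auto_join, blocked))    # False
```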

## Guest and shared channels

Claude checks a channel for guests and for sharing across workspaces before it replies there. The messages those checks post look alike, but most are refusals and one is a notice on a reply Claude goes on to give. Match the exact message text before changing anything; each message has a different cause and a different fix.

A channel created at the Enterprise Grid organization level rather than inside a single workspace counts as shared across workspaces even when it appears in only one workspace's sidebar, so a channel can hit the shared-channel messages below despite looking like an ordinary single-workspace channel.
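
Because the messages differ by only a few words, matching on how each one begins is more reliable than matching on a keyword such as "shared". The sketch below maps the opening text of each fixed message in this section to its entry; the `find_entry` helper is hypothetical, and it assumes the pasted text starts with the message as quoted on this page.

```python
from typing import Optional

# Opening text of each fixed message -> the entry on this page that covers it.
ENTRIES = {
    "Claude doesn't respond in channels that include guests":
        "Claude doesn't respond in channels that include guests",
    "Couldn't check this channel just now":
        "Couldn't check this channel just now",
    "This channel is shared across multiple workspaces":
        "This channel is shared across multiple workspaces",
    "This channel is shared with a workspace Claude hasn't been added to":
        "This channel is shared across multiple workspaces",
    "This channel is shared among several Claude workspaces":
        "This channel is shared among several Claude workspaces",
    "This channel is open to more than one Slack workspace":
        "This channel is open to more than one Slack workspace",
    "This channel is now shared across multiple workspaces":
        "This channel is now shared across multiple workspaces",
    "Claude can't work with you in this conversation":
        "Claude can't work with you in this conversation",
    "Claude couldn't check your Slack workspace right now":
        "Claude can't work with you in this conversation",
}


def find_entry(message: str) -> Optional[str]:
    """Return the matching entry title, or None if no fixed message matches."""
    text = message.strip().replace("\u2019", "'")  # normalize curly apostrophes
    for prefix, entry in ENTRIES.items():
        if text.startswith(prefix):
            return entry
    return None


print(find_entry("This channel is now shared across multiple workspaces, so..."))
```

A `None` result suggests the reply isn't one of the fixed messages, such as a refusal Claude wrote in its own words.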

### Claude doesn't respond in channels that include guests

**What you see**

Claude replies in the channel:

> Claude doesn't respond in channels that include guests. You can remove the guests from this channel (Channel details -> Members -> filter by "guests"), or a claude.ai organization owner can allow it in Claude Tag settings under Advanced -> "Allow Claude to work in channels with guests".

The setting the message names is labeled **How should Claude work in channels with guests** in the admin console, and "Claude Tag settings" links to the admin page where that setting lives. The role the message names is a claude.ai organization owner, not a Slack admin.

**What it means**

The channel includes at least one Slack guest account, and **How should Claude work in channels with guests** is set to **Restrict** for this channel's scope. **Restrict** is the default.

**How to resolve**

Either fix works:

* Remove the guests from the channel, or move the conversation to a channel with no guests; this changes no settings, so no other channel is affected.
* Change **How should Claude work in channels with guests** for the scope covering this channel. Go to [`claude.ai/admin-settings/claude-tag`](https://claude.ai/admin-settings/claude-tag), open the **Channels** tab under **Claude's access**, select the channel, its workspace, or **Slack**, and open the page's **Advanced** tab. **Channel only** restores replies with [channel-only access](/docs/claude-tag/admins/restrict-access#how-channel-only-works). **Full access** restores replies with the scope's full access, and only an organization Owner can choose it. See [restrict guest channels](/docs/claude-tag/admins/restrict-access#restrict-guest-channels) for what each value exposes.

Either value applies to every guest channel that scope covers. To limit the change to one channel, set the value on the channel's own page.

Claude can't search the workspace from a channel that includes guests, even under **Full access**. Removing the guests restores search as well.

If the fix worked, a mention in the channel gets a reply.
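
The effect of each value can be summarized in a short model. It is a sketch rather than Claude's implementation: the `Outcome` type and function names are hypothetical, and it assumes the narrowest scope with a value set takes priority.

```python
from dataclasses import dataclass
from typing import Optional


@dataclass(frozen=True)
class Outcome:
    replies: bool
    access: Optional[str]
    can_search_workspace: bool


def effective_policy(values_narrowest_first: list[Optional[str]]) -> str:
    """Pick the first value set (assumed priority); Restrict is the default."""
    return next((v for v in values_narrowest_first if v is not None), "Restrict")


def outcome(policy: str, has_guests: bool) -> Outcome:
    """Model what Claude does in a channel under the guest setting."""
    if not has_guests:
        return Outcome(True, "full", True)
    if policy == "Restrict":
        return Outcome(False, None, False)
    access = "channel-only" if policy == "Channel only" else "full"
    return Outcome(True, access, False)  # no workspace search while guests remain


# Channel sets Channel only; workspace and Slack page leave the value unset.
policy = effective_policy(["Channel only", None, None])
print(outcome(policy, has_guests=True))
```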

### Couldn't check this channel just now

**What you see**

Claude replies in the channel:

> Couldn't check this channel just now. Please try again in a moment.

**What it means**

Claude couldn't complete its check for guests in this channel because either the guest-policy lookup or the Slack membership check briefly failed. It declined this reply rather than risk posting where a guest might see it. This isn't a configuration error.

**How to resolve**

1. Mention Claude again; the retry usually clears it.
2. If one channel hits this repeatedly, the membership check may be failing on an unusually large channel. Setting **How should Claude work in channels with guests** to **Full access** on the channel's page makes Claude skip the guest check there, so this message usually stops; set on a wider scope, it skips the check in every channel that scope covers. Weigh [what Full access exposes](#claude-doesn%E2%80%99t-respond-in-channels-that-include-guests) first.
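
This behavior is a fail-closed check: when a lookup errors, Claude declines instead of guessing. A minimal sketch follows; the function names and the use of `TimeoutError` for a failed lookup are placeholders for illustration.

```python
from typing import Callable

RETRY = "Couldn't check this channel just now. Please try again in a moment."


def guarded_reply(get_policy: Callable[[], str],
                  has_guests: Callable[[], bool]) -> str:
    """Decline with the retry message if either lookup fails."""
    try:
        # Full access skips the guest check.
        if get_policy() == "Full access":
            return "reply"
        guests = has_guests()
    except TimeoutError:
        return RETRY  # fail closed rather than risk posting in front of a guest
    return "apply guest policy" if guests else "reply"


def slow_membership() -> bool:
    """Hypothetical membership check that fails on a very large channel."""
    raise TimeoutError


print(guarded_reply(lambda: "Restrict", slow_membership) == RETRY)  # True
print(guarded_reply(lambda: "Full access", slow_membership))        # reply
```

Under **Full access**, Claude skips the guest check, so this message usually stops.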

### This channel is shared across multiple workspaces

**What you see**

Claude replies in the channel:

> This channel is shared across multiple workspaces, and Claude can't verify whether it includes guests, so Claude can't respond here.

If Claude can't verify the membership because the channel is shared with a workspace in your Enterprise Grid where the Claude app isn't installed, the reply reads instead:

> This channel is shared with a workspace Claude hasn't been added to, so Claude can't check the channel for guests and can't respond here. A Slack org admin can add Claude to that workspace.

The same check also refuses requests made from another conversation, such as asking Claude to post a message in the channel, with a message ending "shared across multiple workspaces and Claude can't verify whether it includes guests".

**What it means**

This message comes from the guest check, not from workspace sharing. **How should Claude work in channels with guests** is set to **Restrict** for this channel's scope, and Claude declines because it can't verify the channel's membership. The most common reason is that the channel is shared across an Enterprise Grid organization.

**How to resolve**

The fix depends on which reply Claude posted:

* If the reply says the channel is shared with a workspace Claude hasn't been added to, have a Slack org admin [add the Claude app to that workspace](/docs/claude-tag/admins/workspaces#set-up-claude-tag-on-enterprise-grid). Once every workspace sharing the channel has the app, the membership check can run.
* Otherwise, use a channel that belongs to a single workspace.

Setting the scope's guest setting to **Full access** removes the guest check that posts this message, but a Grid-shared channel still doesn't behave like a single-workspace one:

* When its workspaces connect to different Claude organizations, Claude posts the refusal in [This channel is shared among several Claude workspaces](#this-channel-is-shared-among-several-claude-workspaces) instead of replying.
* When they all connect to your Claude organization and **Respond in all channels** is on, Claude replies with only your organization's default access and settings, as described in [This channel is open to more than one Slack workspace](#this-channel-is-open-to-more-than-one-slack-workspace).
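
These outcomes for a Grid-shared channel can be sketched as one decision. The function name and return strings are hypothetical, and the sketch doesn't model workspaces that aren't paired to any Claude organization.

```python
def shared_channel_result(policy: str, membership_verified: bool,
                          paired_orgs: list[str],
                          respond_in_all_channels: bool) -> str:
    """Model the reply in a channel shared across Grid workspaces.

    paired_orgs holds the Claude organization of each sharing workspace.
    """
    # Under Restrict, the guest check runs first and can refuse the reply.
    if policy == "Restrict" and not membership_verified:
        return "refuse: guests can't be verified"
    if len(set(paired_orgs)) > 1:
        return "refuse: several Claude organizations"
    if respond_in_all_channels:
        return "reply with organization defaults"
    return "not modeled here"


# Hypothetical organization names.
print(shared_channel_result("Full access", False, ["acme", "acme-trial"], True))
print(shared_channel_result("Full access", False, ["acme", "acme"], True))
```

**Full access** only removes the first branch; it can't change the second.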

### This channel is shared among several Claude workspaces

**What you see**

Claude replies in the channel:

> This channel is shared among several Claude workspaces, so Claude cannot respond here.

The reply appears only when someone mentions Claude directly, or addresses it in a thread it already joined. Other messages in the channel get no reply at all.

**What it means**

The channel is shared across more than one Slack workspace in your Enterprise Grid, and those workspaces are paired to different Claude organizations. No single organization's settings cover the channel, so Claude declines regardless of the guest policy or any scope setting. Claude also declines when it can't confirm that the workspaces share one Claude organization.

A workspace that isn't paired to any Claude organization is a different case, covered in [Channels shared with an unpaired workspace](/docs/claude-tag/admins/restrict-access#channels-shared-with-an-unpaired-workspace).

Two similar messages come from different situations. [This channel is shared across multiple workspaces](#this-channel-is-shared-across-multiple-workspaces) is the guest case, and [This channel is open to more than one Slack workspace](#this-channel-is-open-to-more-than-one-slack-workspace) is the notice Claude posts on a reply that uses your organization's default settings.

**How to resolve**

Move the conversation to a channel that belongs to a single workspace, or to a DM.

### This channel is open to more than one Slack workspace

**What you see**

Claude posts a notice in the thread, then answers the request:

> This channel is open to more than one Slack workspace, so Claude uses your organization's default settings here, not workspace- or channel-specific ones. A Claude organization owner can change the defaults in [Claude Tag settings](https://claude.ai/admin-settings/claude-tag).

**What it means**

The channel is shared across more than one Slack workspace, and every one of those workspaces belongs to your Claude organization. Claude works there, but only with the access and settings on your [**Slack** page](/docs/claude-tag/admins/attach-to-scope), which apply in every workspace. Bundles, access, instructions, and memory added to a workspace or to this channel don't apply.

Claude posts the notice about once a month in each such channel, not on every reply, so replies there run under the same defaults even when no notice accompanies them.

**How to resolve**

Nothing is broken. To use a channel's own repositories, connectors, or instructions, work in a channel that belongs to a single workspace, or add what the channel needs on the **Slack** page. In a single-workspace channel, requests use that channel's own configuration and the notice doesn't appear.

The notice also appears in a [channel shared with an unpaired workspace](/docs/claude-tag/admins/restrict-access#channels-shared-with-an-unpaired-workspace), where people from that workspace may be able to use Claude under your organization.
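
The sketch below shows which access applies in such a channel, whether or not the notice accompanies a reply. The function name and connector names are hypothetical.

```python
def effective_connectors(slack_page: set[str], workspace: set[str],
                         channel: set[str], workspace_count: int) -> set[str]:
    """Shared channels get only the Slack page's access."""
    if workspace_count > 1:
        return set(slack_page)
    return slack_page | workspace | channel  # includes access inherited from wider scopes


# Hypothetical connectors on each scope, in a channel shared by two workspaces.
print(sorted(effective_connectors({"drive"}, {"github"}, {"jira"}, 2)))  # ['drive']
```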

### Claude isn't available in channels shared across your Enterprise Grid

**What you see**

You ask Claude to do something that involves a channel shared across your Enterprise Grid, and Claude declines. Claude writes the refusal in its own words, so the wording you see may differ. It can give this reason:

> Claude isn't available in channels shared across your Enterprise Grid

**What it means**

The request needed Claude to act in a channel that's shared across more than one workspace in your Enterprise Grid. The reply appears in whichever conversation you made the request; the entries above cover the replies Claude posts in the shared channel itself.

Claude can't write to the channel from a conversation outside it, even if every workspace sharing the channel belongs to your Claude organization and Claude answers direct mentions there.

**How to resolve**

Point the request at a channel that belongs to a single workspace, or move the conversation to one.

### This channel is now shared across multiple workspaces

**What you see**

Claude posts in the thread:

> This channel is now shared across multiple workspaces, so this thread's earlier session can't continue here. Please @-mention me in a new thread.

**What it means**

The channel became shared after this thread's session started, so the session is still bound to one workspace's configuration and can't continue in front of every workspace that now sees the channel.

**How to resolve**

Mention Claude in a new thread; new threads start under the channel's current sharing.

### Claude can't work with you in this conversation

**What you see**

In a channel shared across workspaces in your Enterprise Grid, a person mentions Claude and gets a notice only they can see:

> Claude can't work with you in this conversation: it couldn't confirm that your Slack workspace belongs to the Claude organization this conversation uses. If your workspace should have access, ask its admin to check which Claude organization it is connected to.

When Claude couldn't finish checking the sender's workspace, the notice reads instead:

> Claude couldn't check your Slack workspace right now. Please try again in a moment. If this keeps happening, ask an admin of your workspace.

**What it means**

In a channel shared across workspaces in your Grid, Claude [checks which workspaces the sender belongs to](/docs/claude-tag/admins/restrict-access#channels-shared-with-an-unpaired-workspace) before it acts on a request. A person's home workspace is the one Slack lists as the workspace on their account. Each of these causes can produce the "Claude can't work with you" notice:

* The sender's home workspace is paired to a different Claude organization.
* The sender isn't in any of your paired workspaces, and another Claude organization is paired to a workspace in the Grid.
* The sender isn't in any of your paired workspaces, and Slack doesn't report a home workspace for them.
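
The three causes above can be sketched as a function that reports which one applies. It is a model of the list, not Claude's implementation; the function name, workspace IDs, and organization names are hypothetical, and it checks the causes in the order listed above.

```python
from typing import Optional


def refusal_cause(home: Optional[str], memberships: set[str],
                  pairings: dict[str, str], my_org: str) -> Optional[str]:
    """Return the cause of the notice, or None if none of the three applies.

    pairings maps each paired workspace in the Grid to its Claude organization.
    """
    if home is not None and pairings.get(home, my_org) != my_org:
        return "home workspace is paired to a different organization"
    if any(pairings.get(ws) == my_org for ws in memberships):
        return None  # the sender is in one of your paired workspaces
    if any(org != my_org for org in pairings.values()):
        return "another organization is paired in the Grid"
    if home is None:
        return "Slack reports no home workspace"
    return None


# Hypothetical Grid: two paired workspaces (ws-a, ws-b) and one unpaired (ws-c).
pairings = {"ws-a": "acme", "ws-b": "other"}
print(refusal_cause("ws-c", {"ws-c"}, pairings, "acme"))
# another organization is paired in the Grid
```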

**How to resolve**

* **"Claude can't work with you", with no other Claude organization paired in the Grid.** Add the sender to a workspace paired to your Claude organization, or [pair their workspace](/docs/claude-tag/admins/workspaces#pair-another-workspace) to your organization.
* **"Claude can't work with you", with another Claude organization paired in the Grid.** Add the sender to a workspace paired to your Claude organization, and use a channel that belongs to that workspace alone.
* **"Claude couldn't check your Slack workspace".** Have the sender try again. If the notice repeats and the app isn't installed for the entire Slack organization, have a Slack Org Owner or Org Admin [install it across the Grid](/docs/claude-tag/admins/workspaces#install-the-app-across-the-grid).

If the fix worked, the sender's next mention doesn't get the notice.

## Console errors

### Couldn't load Slack scopes

**What you see**

A banner on the **Slack** page or on a workspace or channel page, each of which you open from the **Channels** tab under **Claude's access** at [`claude.ai/admin-settings/claude-tag`](https://claude.ai/admin-settings/claude-tag), reads:

> Couldn't load Slack scopes. Reload the page to try again.

The same failure on the **Claude's access** tabs themselves reads "Couldn't load Claude's access. Try again." with a **Retry** button.

**What it means**

The request that loads your scope list from Claude's backend failed; it isn't a Slack permissions problem, and your configuration is intact.

**How to resolve**

1. Reload the page, or select **Retry**. This usually clears the error; if it worked, the page's settings or the tab's list load.
2. If the banner persists across reloads, check [`status.anthropic.com`](https://status.anthropic.com) for an active incident and try again in a few minutes.
3. If it continues with no incident posted, contact [Anthropic support](https://support.claude.com) with the time it occurred.

### Already connected to a different organization

**What you see**

You paste a pairing code on the setup page and the console rejects it, saying the workspace is already connected to a different organization.

**What it means**

A Slack workspace can pair with only one Claude organization at a time, and this one is already paired elsewhere. If your company has more than one Claude organization, the existing pairing is often in a test or trial org.
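
The one-organization rule, and the cost of moving a pairing, can be sketched with a small in-memory model. The `PairingRegistry` class, its methods, and all names in the example are hypothetical, not a Claude Tag API.

```python
class PairingRegistry:
    """Hypothetical model: each workspace pairs with at most one organization."""

    def __init__(self) -> None:
        self.org_by_workspace: dict[str, str] = {}
        self.data_by_workspace: dict[str, list[str]] = {}

    def pair(self, workspace: str, org: str) -> None:
        current = self.org_by_workspace.get(workspace)
        if current is not None and current != org:
            raise ValueError("Already connected to a different organization")
        self.org_by_workspace[workspace] = org
        self.data_by_workspace.setdefault(workspace, [])

    def disconnect(self, workspace: str) -> None:
        # Disconnecting also drops the workspace's data, with no way back.
        self.org_by_workspace.pop(workspace, None)
        self.data_by_workspace.pop(workspace, None)


registry = PairingRegistry()
registry.pair("ws-a", "acme-trial")
registry.data_by_workspace["ws-a"].append("memory")

try:
    registry.pair("ws-a", "acme")
except ValueError as error:
    print(error)  # Already connected to a different organization

registry.disconnect("ws-a")
registry.pair("ws-a", "acme")
print(registry.data_by_workspace["ws-a"])  # []
```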

**How to resolve**

1. Find the Claude organization that holds the pairing. Check any other organizations your company has.
2. Have an Owner in that organization [disconnect the workspace](/docs/claude-tag/admins/workspaces#revoke-a-pairing) under **Connected workspaces** on their **Slack** page.
3. Send `@Claude connect` again for a fresh code and redeem it on your own organization's setup page.

> [!WARNING]
>
> Disconnecting deletes the workspace's Claude data, including its memory, channel configurations, sessions, and the routines set up in its channels. The deletion can't be undone. See [Data lifecycle and deletion](/docs/claude-tag/concepts/data-lifecycle) for the full list of what's deleted.

### This workspace is connected to a different Claude organization

**What you see**

You select **Connect Claude account** and sign in, but the browser page refuses the connection and names the organization mismatch. Claude also DMs you:

> **This workspace is connected to a different Claude organization**
>
> Sign in with an account from that organization and click **Connect Claude account** again. To use your organization here instead, ask a Slack workspace admin.
>
> Signed in to a different Claude account in your browser? Sign out at claude.ai first, then click **Connect Claude account**.

If the workspace is covered by an [Enterprise Grid pairing](/docs/claude-tag/admins/workspaces#pair-an-enterprise-grid) rather than paired on its own, the DM is instead titled **This workspace isn't set up for your Claude organization yet** and adds that a Slack admin of the workspace can run `@Claude connect` to pair that one workspace with your organization.

**What it means**

The Claude account you signed in with belongs to a different Claude organization than the one this Slack workspace is paired with, so Claude refused the connection and left nothing connected. The connect flow uses whichever Claude account your browser is already signed in to, which may not be the account you meant to connect.

If the console rejected a workspace pairing code during setup, see [Already connected to a different organization](#already-connected-to-a-different-organization) instead.

**How to resolve**

Connect a Claude account that belongs to the organization your Slack workspace is paired with:

1. If your browser is signed in to a different Claude account, sign out at [claude.ai](https://claude.ai).
2. DM `@Claude`.
3. Select **Connect Claude account**.
4. Sign in with an account from the paired organization.

### Claim code is invalid, expired, or already used

**What you see**

You paste a pairing code on the setup page and the console says the claim code is invalid, expired, or already used.

**What it means**

Pairing codes are single-use and expire 15 minutes after Claude posts them. The code you pasted was already redeemed, has expired, or came from a different workspace. On Enterprise Grid, the reply to a Grid org admin includes two codes: a workspace code (starting with `workspace_`) and a Grid-wide code (starting with `enterprise_`).
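
The following minimal sketch models these rules so you can reason about why a code was rejected. The function and parameter names are hypothetical, and the sample code value is a placeholder. It isn't how the console validates codes.

```python
from datetime import datetime, timedelta

# Codes expire 15 minutes after Claude posts them.
CODE_LIFETIME = timedelta(minutes=15)


def rejection_reasons(
    posted_at: datetime, now: datetime, redeemed: bool, same_workspace: bool
) -> list[str]:
    """Hypothetical helper: list every rule the pasted code breaks."""
    reasons = []
    if redeemed:
        reasons.append("already used")
    if now - posted_at >= CODE_LIFETIME:
        reasons.append("expired")
    if not same_workspace:
        reasons.append("different workspace")
    return reasons


def code_scope(code: str) -> str:
    """Hypothetical helper: tell the two Enterprise Grid codes apart by prefix."""
    if code.startswith("enterprise_"):
        return "grid"
    if code.startswith("workspace_"):
        return "workspace"
    return "unknown"


posted = datetime(2025, 1, 1, 9, 0)  # Placeholder time
print(rejection_reasons(posted, posted + timedelta(minutes=20), False, True))  # ['expired']
print(code_scope("enterprise_example"))  # grid
```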

**How to resolve**

Ask the Slack admin to send `@Claude connect` again and paste the fresh code right away. Reinstalling the app is not required.

### You don't have permission to change this setting

**What you see**

You change a Claude Tag setting at [`claude.ai/admin-settings/claude-tag`](https://claude.ai/admin-settings/claude-tag), or on the **Admin** tab of a channel's [Configure page](/docs/claude-tag/users/good-habits#configure-claude-for-a-channel), and an error message appears:

> You don't have permission to change this setting. Your previous setting is unchanged.

**What it means**

Your role lets you open the Claude Tag settings but doesn't include permission to change this one. Some settings, such as **Channels Claude can search**, need an Owner of your Claude organization even when your role includes the **Claude Tag Admin** permission.

**How to resolve**

Ask an Owner of your Claude organization to make the change. To check which settings need an Owner before you ask, see [Delegate Claude Tag administration](/docs/claude-tag/admins/restrict-access#delegate-claude-tag-administration).

## Nothing responds

Most of the silence problems in this section span a whole workspace or channel and come down to the app's authorization or configuration. If Claude stays silent in one thread but answers everywhere else, a setting isn't the cause. Either Claude's session for that thread is stuck, or the thread is muted. See [Claude went silent in one thread, but responds elsewhere](#claude-went-silent-in-one-thread-but-responds-elsewhere).

### Claude went silent in one thread, but responds elsewhere

**What you see**

In one thread, a working indicator appeared under a request and no reply followed, while Claude kept answering normally in other channels and threads.

**What it means**

First check the thread for either of two notices from Claude:

* A notice that begins `:mute: Claude is muted in this thread` means the thread is muted and the session isn't stuck. Selecting the thumbs-down button under one of Claude's replies mutes the thread and posts that notice.
* A notice that ends `stopped Claude's response in this thread. Mention @Claude to pick up again.` means someone selected **Stop** on the working indicator. The session is intact, and a mention continues it.

To bring Claude back to a muted thread, send `@Claude !unmute` in the thread or @-mention Claude there, as [Thumbs-down button and muting](/docs/claude-tag/users/commands#thumbs-down-button-and-muting) describes.

Without either notice, the session behind that thread is stuck: it hasn't replied and hasn't posted an error. Because Claude responds everywhere else, the problem is confined to that one session, and none of the workspace-level fixes in the entries below apply.
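
This triage can be sketched as a check on the text of Claude's messages. The two notice strings come from this entry; the function name is hypothetical. The sketch applies only when Claude still responds in other threads.

```python
MUTE_PREFIX = ":mute: Claude is muted in this thread"
STOP_SUFFIX = "stopped Claude's response in this thread. Mention @Claude to pick up again."


def triage_silent_thread(claude_messages: list[str]) -> str:
    """Hypothetical helper. Pass Claude's recent messages in the thread, oldest first."""
    for text in reversed(claude_messages):
        if text.startswith(MUTE_PREFIX):
            return "muted"  # Send `@Claude !unmute` or mention Claude
        if text.endswith(STOP_SUFFIX):
            return "stopped"  # The session is intact; a mention continues it
    return "stuck"  # Neither notice is present


print(triage_silent_thread([MUTE_PREFIX + "."]))  # muted
print(triage_silent_thread([]))  # stuck
```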

**How to resolve**

Have someone in the thread send [`@Claude !restart`](/docs/claude-tag/users/commands#restart-a-stuck-or-wrong-context-session). The command archives the stuck session and starts a fresh one that rereads the thread, so a follow-up message in the same thread gets an answer. Starting a new thread and restating the request also works.

> [!WARNING]
>
> Restarting abandons whatever the session was midway through, and there's no way to resume it. A silent session may still be working through a long task, so treat `!restart` as a last resort.

If the same request stalls again on the fresh session, send [feedback](/docs/claude-tag/users/commands#send-feedback) from that thread so Anthropic can investigate.

### Claude is silent everywhere in the workspace

**What you see**

Mentions get no reaction and no reply in every channel and DM in the workspace, and nothing was changed on the Claude side.

**What it means**

Slack can revoke the Claude app's authorization for a workspace without any admin action and with no change on the Claude side.

On Enterprise Grid, the organization-level install can lose its authorization the same way, and then every workspace in the Grid goes silent. See [Claude is silent everywhere on Enterprise Grid](#claude-is-silent-everywhere-on-enterprise-grid).

**How to resolve**

Reinstall the Claude app over the existing install to restore the lost authorization. Don't uninstall first, because uninstalling [deletes the workspace's Claude data](/docs/claude-tag/concepts/data-lifecycle#actions-in-slack).

1. As a Slack workspace admin, open [Claude for Slack](https://claude.com/claude-for-slack) and select **Add to Slack**.
2. Approve the consent screen Slack shows. If Slack shows **Unapproved permissions requested** instead of finishing the install, see [Unapproved permissions requested](#unapproved-permissions-requested).
3. Mention `@Claude` anywhere in the workspace. If the reinstall worked, the mention gets a reaction and a reply. A reply that says the workspace isn't set up means the workspace needs to be paired with your Claude organization again; see [This workspace isn't set up for Claude Tag yet](#this-workspace-isn%E2%80%99t-set-up-for-claude-tag-yet).

### Claude is silent everywhere on Enterprise Grid

**What you see**

Mentions get no reaction and no reply in every channel and DM across the Grid, and nothing was changed on the Claude side.

**What it means**

On Enterprise Grid, the Claude app's organization-level authorization can be revoked on Slack's side without anything changing in Claude. When it is, Claude never receives the mentions at all.

**How to resolve**

Reinstall over the existing app. Don't uninstall first; installing over the existing app is what preserves your settings.

1. As a Slack org owner or org admin, sign in to one of the Grid's workspaces, not the organization-level admin page. The install option appears only from inside a workspace.
2. Open [Claude for Slack](https://claude.com/claude-for-slack), select **Add to Slack**, and choose **Install to entire organization**.
3. Mention `@Claude` anywhere. If the reinstall worked, the mention gets a reaction and a reply. The pairing survives the reinstall, so a normal reply means you're done. A reply that says the workspace isn't set up means the pairing needs to be redone; see [This workspace isn't set up for Claude Tag yet](#this-workspace-isn%E2%80%99t-set-up-for-claude-tag-yet).

### DMs never respond on Enterprise Grid

**What you see**

Channels in the paired workspace work normally, but some users' direct messages with Claude answer with a redirect to setup instructions, even after their account connects.

**What it means**

On Enterprise Grid, one-to-one direct messages follow each user's home workspace, not the workspace you paired. A user homed in a Grid workspace the pairing doesn't cover gets the setup redirect in DMs.
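
A minimal sketch of this rule shows why only some users are affected. The function, parameters, and workspace names are hypothetical, and it assumes a Grid-wide pairing covers every home workspace in the Grid.

```python
def dm_gets_setup_redirect(
    home_workspace: str, paired_workspaces: set[str], grid_paired: bool
) -> bool:
    """Hypothetical helper: DMs follow the user's home workspace."""
    # Assumption: a Grid-wide pairing covers every workspace in the Grid.
    covered = grid_paired or home_workspace in paired_workspaces
    return not covered


paired = {"engineering"}  # Placeholder: only one workspace is paired
print(dm_gets_setup_redirect("engineering", paired, grid_paired=False))  # False
print(dm_gets_setup_redirect("sales", paired, grid_paired=False))  # True
print(dm_gets_setup_redirect("sales", paired, grid_paired=True))  # False
```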

**How to resolve**

Pair the whole Grid rather than one workspace. When a Grid Org Owner or Org Admin sends `@Claude connect`, the reply includes two codes; redeem the one starting with `enterprise_` (not the `workspace_` one) in the pairing step. See [Pair on Enterprise Grid](/docs/claude-tag/admins/workspaces#pair-an-enterprise-grid).

### This workspace isn't set up for Claude Tag yet

**What you see**

Claude replies to a mention or a direct message:

> This workspace isn't set up for Claude Tag yet. A workspace admin can run `@Claude connect`, or set it up here.

The reply varies with the sender: someone who isn't a Slack workspace admin is told to ask a Slack workspace admin to run `@Claude connect`, without the settings link. In a channel shared across workspaces in an Enterprise Grid where none of the sharing workspaces is paired yet, the reply reads "None of the Slack workspaces this channel is shared with is set up for Claude Tag yet. A workspace admin can set one up here."

**What it means**

The Slack workspace hasn't been paired with a Claude organization on a [Team or Enterprise plan](/docs/claude-tag/overview#plans-that-include-claude-tag). The shared-channel reply means that none of the workspaces sharing the channel has been paired.

**How to resolve**

Run [the pairing flow](/docs/claude-tag/admins/setup-overview#pair-your-slack-workspace). If the fix worked, a mention in the workspace gets a reply. For direct messages on Enterprise Grid, see [DMs never respond on Enterprise Grid](#dms-never-respond-on-enterprise-grid).

### The legacy Claude in Slack bot is retired effective October 5, 2026

**What you see**

You mention Claude in a channel, and instead of doing what you asked, it replies with a notice that begins ":warning: The legacy Claude in Slack bot is retired effective October 5, 2026 and no longer responds in channels."

**What it means**

The workspace is paired with your Claude organization, but the channel's or workspace's **Claude Tag version** is set to **Legacy (disabled)**.

**How to resolve**

At [`claude.ai/admin-settings/claude-tag`](https://claude.ai/admin-settings/claude-tag), check the **Claude Tag version** on the **Advanced** tab of the channel's page, then of its workspace's page, and set it to **New**. **Inherit** works only when the workspace, or the **Slack** page above it, is set to **New**. See [Migrate from the earlier Claude in Slack](/docs/claude-tag/admins/migrate-from-earlier). If the fix worked, the next mention in the channel gets a reply from Claude.
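
One way to picture **Inherit** is as a walk from the channel up to the **Slack** page. **Inherit** uses the parent's value and isn't shown on the **Slack** page; the function name is hypothetical, and the setting values mirror the labels in this entry.

```python
def effective_version(channel: str, workspace: str, slack_page: str) -> str:
    """Hypothetical helper: resolve the Claude Tag version for a channel."""
    # "Inherit" uses the parent's value.
    for setting in (channel, workspace):
        if setting != "Inherit":
            return setting
    return slack_page  # "Inherit" isn't shown on the Slack page


print(effective_version("Inherit", "Inherit", "New"))  # New
print(effective_version("Inherit", "Legacy (disabled)", "New"))  # Legacy (disabled)
```

A workspace left on **Legacy (disabled)** keeps its inheriting channels on the legacy version even when the **Slack** page is set to **New**, which is why you check the workspace's page too.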

### Claude Tag is turned off for your organization

**What you see**

Claude replies to a mention:

> Claude Tag has been turned off for your Claude organization (the one this Slack workspace is connected to). A Claude admin for that organization can turn it back on in Claude admin settings.

The same reply appears on every surface: channel mentions, DMs, and `@Claude connect`. In a DM, the parenthetical instead names the organization your connected claude.ai account belongs to, because that's the organization whose setting failed the check.

**What it means**

The **Enable Claude Tag in Slack** switch is off in admin settings, or your organization isn't enabled for Claude Tag. The switch that matters is the one in the Claude organization the reply's parenthetical points to.

An Owner may find that the switch can't be turned on, and that hovering over it shows "Your organization's policy doesn't allow changing this setting." In that case, a compliance configuration on your Claude organization is blocking Claude Tag, and an Owner can't turn it on, even though the reply says an admin can. [Plan and organization requirements](/docs/claude-tag/admins/healthcare#plan-and-organization-requirements), on the healthcare organizations page, lists the configurations under which Claude Tag isn't available.

**How to resolve**

If the switch can't be turned on, start at step 2. If the switch can't be turned on and the workspace is already paired to the intended organization, ask your account team about creating a separate Claude organization without the blocking compliance configuration, and connect your Slack workspace to that organization instead.

1. An Owner turns on the **Enable Claude Tag in Slack** switch at [`claude.ai/admin-settings/claude-tag`](https://claude.ai/admin-settings/claude-tag). If the switch was the problem, a mention in Slack now gets a normal reply.
2. If the message persists, check which Claude organization the workspace is paired to. If your company has more than one (a trial organization alongside the main one, for example), an Owner in the wrong organization can [revoke the pairing](/docs/claude-tag/admins/workspaces#revoke-a-pairing) so you can pair the workspace to the right one.
3. If the right organization has the switch on and the message persists, contact your account team to confirm Claude Tag is enabled for it.

> [!WARNING]
>
> Revoking the pairing deletes the workspace's Claude data, including its memory, channel configurations, sessions, and the routines set up in its channels. The deletion can't be undone. See [Data lifecycle and deletion](/docs/claude-tag/concepts/data-lifecycle) for the full list of what's deleted.

### Claude Tag is unavailable because Routines are not enabled

**What you see**

Claude replies to a mention or a DM:

> Claude Tag is unavailable because Routines aren't enabled for your organization. Admins can manage Routines at claude.ai → Admin settings → Capabilities → Remote sessions.

When Claude can't check the setting in the moment, the reply reads "Couldn't verify your organization's settings right now. Please try again in a moment." instead.

**What it means**

Either the **Scheduled tasks** switch is off for your organization, or a restriction on your organization blocks Claude Tag. The reply calls scheduled tasks Routines. Anyone who mentions Claude in a channel or DMs it gets this reply, and Claude does no work. The "Couldn't verify" reply means the check couldn't complete rather than that scheduled tasks are off.

**How to resolve**

An admin goes to [**Organization settings > Capabilities**](https://claude.ai/admin-settings/capabilities#claude-code-routines) and, if the **Scheduled tasks** switch is off, turns it on. Then mention Claude again; a normal reply means the setting took effect. If the switch is already on, can't be changed, or doesn't clear the reply, contact your account team. For the "Couldn't verify" reply, wait a moment and mention Claude again.

### Restricted compliance settings block Claude Tag

**What you see**

Claude replies to a mention in a channel:

> Claude isn't available for organizations with restricted compliance settings.

In a DM with Claude, on the Claude app's **Home** tab, and in Slack's assistant panel, the message reads instead:

> Claude in Slack is not available for your organization

In a DM and in the assistant panel, that message is shown only to you and isn't kept in the conversation, while the **Home** tab continues to show it.

Other Claude Tag actions in the same organization return similar messages that end with "not available for organizations with restricted compliance settings."

**What it means**

Your Claude organization has a restricted compliance configuration, such as Zero Data Retention (ZDR). Claude Tag retains channel memory and session transcripts, so it isn't available to organizations under that configuration; see [what Claude Tag retains](/docs/claude-tag/concepts/security-and-data).

**How to resolve**

1. In a channel, the message is about the organization the workspace is paired to. Check which Claude organization that is. If your company has more than one, such as a trial organization alongside the main one, the workspace may be paired to the wrong one; an Owner in that organization can [revoke the pairing](/docs/claude-tag/admins/workspaces#revoke-a-pairing) so you can pair the workspace to the right one.
2. In a DM or on Claude's **Home** tab, the message is about the organization your own Claude account is connected to. If you also belong to a Claude organization without a restricted compliance configuration, select **Disconnect** on Claude's **Home** tab, then reconnect with that organization active.
3. If the organization in question is the intended one, no setting lifts the restriction; Claude Tag isn't available to organizations under it. Contact your account team with questions about your organization's compliance configuration.
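
The steps above can be sketched as one decision: find the organization the message refers to, then compare it with the one you intended. The function, surface labels, and organization names are hypothetical.

```python
def compliance_next_step(
    surface: str, paired_org: str, account_org: str, intended_org: str
) -> str:
    """Hypothetical helper. `surface` is "channel", "dm", or "home" (assumed labels)."""
    in_channel = surface == "channel"
    # Channels refer to the paired organization; DMs and Home refer to your account's.
    org_in_question = paired_org if in_channel else account_org
    if org_in_question == intended_org:
        return "contact your account team"  # No setting lifts the restriction
    if in_channel:
        return "revoke the pairing and pair the right organization"
    return "disconnect and reconnect with the right organization"


print(compliance_next_step("channel", "trial", "main", "main"))
# revoke the pairing and pair the right organization
```

Revoking a pairing deletes the workspace's Claude data and can't be undone, so confirm which organization is paired before you take that branch.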

### Claude is disabled in this channel

**What you see**

Claude replies in the channel:

> Claude is disabled in this channel. Your admin can re-enable it here.

Only the first sentence is fixed. A sender who isn't a Slack workspace admin is told to ask their Claude workspace owner to re-enable it, with a link to the Claude Tag product page instead of admin settings.

In a channel shared across workspaces in your Enterprise Grid, you can instead see a notice that starts "Claude is off in channels shared across your Slack workspaces".

**What it means**

This channel's **Enable Claude Tag in this channel** switch is off. The off state is set on the channel's own page, inherited from its workspace, or inherited from the **Slack** page when that page's **Respond in all channels** switch is off.

If the **Slack** page has a single [**Respond in channels** switch](/docs/claude-tag/admins/workspaces#turn-claude-tag-on-or-off-on-the-team-plan) instead of per-channel switches, "Claude is disabled in this channel" means that switch is off, or the channel's workspace is switched off on its own.

The notice about channels shared across your Slack workspaces means **Respond in all channels** is off.
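
For the per-channel layout, this sketch shows which page to look at. The names are hypothetical, `None` stands for an inherited switch, and the nearest explicit setting wins. It doesn't model the single **Respond in channels** switch.

```python
from typing import Optional


def channel_state(
    channel: Optional[bool],
    workspace: Optional[bool],
    respond_in_all_channels: bool,
    shared_across_workspaces: bool = False,
) -> tuple[bool, str]:
    """Hypothetical helper: return (enabled, page that decides it)."""
    # A channel shared across workspaces uses only the Slack page's settings.
    if shared_across_workspaces:
        return respond_in_all_channels, "Slack"
    # The nearest explicit setting wins; None means inherited.
    if channel is not None:
        return channel, "channel"
    if workspace is not None:
        return workspace, "workspace"
    return respond_in_all_channels, "Slack"


print(channel_state(None, False, True))  # (False, 'workspace')
print(channel_state(True, None, False, shared_across_workspaces=True))  # (False, 'Slack')
```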

**How to resolve**

An Owner or a [Claude Tag admin](/docs/claude-tag/admins/restrict-access#delegate-claude-tag-administration) turns the channel back on:

1. Open [`claude.ai/admin-settings/claude-tag`](https://claude.ai/admin-settings/claude-tag).
2. Under **Claude's access**, open the **Channels** tab and select the channel.
3. On the **General** tab, turn on the **Enable Claude Tag in this channel** switch.

For the notice about channels shared across your Slack workspaces, select the **Slack** row in step 2 and turn on **Respond in all channels** in step 3. Turning on a channel's own switch won't clear that notice.

If the switch is inherited from the **Slack** page, you can instead select the **Slack** row on the **Channels** tab and turn on **Respond in all channels** at the top of its **General** tab. That also turns Claude back on in every other channel that inherits the switch from the **Slack** page.

If the **Slack** page has a single [**Respond in channels** switch](/docs/claude-tag/admins/workspaces#turn-claude-tag-on-or-off-on-the-team-plan) instead of per-channel switches, select the **Slack** row on the **Channels** tab and check that **Respond in channels** is on. If the fix worked, a mention in the channel gets a reply.

## Access and connections

Access and connection errors usually mean Claude responded but couldn't reach a connected service, a repository, or a capability the sender's seat doesn't include. A channel still set to **Legacy (disabled)** gets [a notice or no reply](/docs/claude-tag/admins/restrict-access#migrate-from-the-earlier-claude-in-slack) rather than an access error.

### Claude says a host isn't allowed or it can't reach the internet

**What you see**

Claude in a channel says a host isn't allowed, a network request was blocked, or it can't fetch a page, even though the request was ordinary HTTP.

**What it means**

A channel session's outbound network access is deny-by-default. For requests that go through [Agent Proxy](/docs/claude-tag/concepts/agent-identity#agent-proxy), a host is reachable when one of these allows it:

* A connector or an [allowed domain](/docs/claude-tag/admins/add-connections#allow-a-host-without-a-credential) that applies to the channel
* The network access setting of the environment the scope's sessions run on

Agent Proxy blocks anything else. For commands Claude runs in the sandbox, a [blocked domain](/docs/claude-tag/admins/add-connections#block-a-domain) can refuse a request to a host that's otherwise allowed.

Web search is separate and works regardless, so Claude can answer from search while being unable to fetch the same page. Enabling web search in claude.ai admin settings doesn't open network access for channels. See [Web search vs. network requests](/docs/claude-tag/concepts/agent-identity#web-search-vs-network-requests).

In an Anthropic-hosted environment, the message "blocked by the network egress proxy" comes from Claude's built-in [fetch tool](/docs/claude-tag/concepts/agent-identity#web-search-vs-network-requests), and a domain entry or a connector doesn't clear it.
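
This simplified sketch contrasts the two paths in an Anthropic-hosted environment: a sandbox command going through Agent Proxy, and the built-in fetch tool. All names and hosts are hypothetical. It leaves out blocked domains, which can refuse a command's request to a host that's otherwise allowed.

```python
from dataclasses import dataclass, field


@dataclass
class ChannelNetwork:
    """Hypothetical view of the network settings that apply to one channel."""

    connector_hosts: set[str] = field(default_factory=set)
    allowed_domains: set[str] = field(default_factory=set)
    environment_hosts: set[str] = field(default_factory=set)


def command_can_reach(net: ChannelNetwork, host: str) -> bool:
    """Deny by default; any one allow source is enough."""
    return host in net.connector_hosts | net.allowed_domains | net.environment_hosts


def fetch_tool_can_reach(net: ChannelNetwork, host: str) -> bool:
    """Domain entries and connectors don't help here; the environment does."""
    return host in net.environment_hosts


net = ChannelNetwork(allowed_domains={"api.example.com"})  # Placeholder host
print(command_can_reach(net, "api.example.com"))  # True
print(fetch_tool_can_reach(net, "api.example.com"))  # False
```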

> [!NOTE]
>
> For sessions behind a [self-hosted Agent Proxy](/docs/claude-tag/concepts/security-and-data#what-a-self-hosted-agent-proxy-sends-to-anthropic), see [Troubleshoot the self-hosted Agent Proxy](https://code.claude.com/docs/en/self-hosted-agent-proxy-troubleshooting#troubleshoot-the-self-hosted-agent-proxy).

**How to resolve**

* For a page that Claude's fetch tool can't reach in an Anthropic-hosted environment, give the channel an [environment that allows the host](/docs/claude-tag/admins/add-connections#broad-web-access-through-the-environment).
* For specific hosts that a command such as `curl` calls through Agent Proxy, [add each one as a domain](/docs/claude-tag/admins/add-connections#add-a-domain) that applies to the channel. For example, use **Add > Domain** on the page of a bundle that applies there. A credential-bearing service belongs in a connector instead.
* For broad access, pin an organization-scoped environment whose network access level is **Full access**. Pin it in the **Environment** setting on the **Advanced** tab of the channel's page, its workspace's page, or the **Slack** page; see [the environment entry below](#channel-sessions-use-the-wrong-environment-or-can%E2%80%99t-find-one).
* For a command's request to a host that's already allowed, check the bundles that apply to the channel for a [blocked domain](/docs/claude-tag/admins/add-connections#block-a-domain). On the bundle's page, find the entry with the **Blocked** badge under **What's in it** and select **Edit** or **Remove** from its menu.

Test in a new thread. If the fix worked, the fetch that failed succeeds there.

### Claude started blocking actions that used to run, such as API calls from routines

**What you see**

Members report that in channel threads and [routine](/docs/claude-tag/users/proactivity) runs, Claude says a permission check blocked an action, and the blocked actions are ones it carried out before, such as calling an external API.

**What it means**

Channel sessions and routines run in [auto mode](https://code.claude.com/docs/en/permission-modes#eliminate-prompts-with-auto-mode), where Claude's permission checker reviews each action and can stop it. The checker runs on Claude Sonnet 5, even when the sessions and routines themselves run on a different model.

On the Enterprise plan, an admin can turn a model off for the whole organization, and while Claude Sonnet 5 is off, the checker blocks actions it would otherwise allow. Actions that an [auto mode allow rule](/docs/claude-tag/admins/customize#auto-mode-allow-rules) names still run. For the setting and the models it affects, see [Models your organization allows](/docs/claude-tag/admins/customize#models-your-organization-allows).
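
A rough sketch shows why turning one model off changes behavior for sessions that run on another. The names are hypothetical.

```python
CHECKER_MODEL = "Claude Sonnet 5"


def action_runs(
    named_by_allow_rule: bool, enabled_models: set[str], checker_would_allow: bool
) -> bool:
    """Hypothetical helper. The session's own model is deliberately not an input."""
    # Actions that an auto mode allow rule names still run.
    if named_by_allow_rule:
        return True
    # With the checker's model off, it blocks actions it would otherwise allow.
    if CHECKER_MODEL not in enabled_models:
        return False
    return checker_would_allow


print(action_runs(False, {CHECKER_MODEL}, True))  # True
print(action_runs(False, set(), True))  # False
print(action_runs(True, set(), True))  # True
```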

**How to resolve**

An Owner or Admin turns Claude Sonnet 5 back on under **Model access** on the [**Models**](https://claude.ai/admin-settings/models) page. If members use [personal connectors](/docs/claude-tag/concepts/personal-connectors#admin-controls-for-personal-connectors) in channels, turn Claude Opus 5 on there too. Sessions and routines keep running on the models you chose for them, and auto mode allow rules you already added can stay.

A routine picks up the change on its next run. If the fix worked, that run completes the API calls the checker was blocking.

### A connection works in one channel but not another

**What you see**

Claude uses a connected service without trouble in one channel, and in another channel says it has no access to the same service.

**What it means**

Access is applied per place. The working channel gets the connector from its own page, its workspace, or a bundle that applies there; the failing one likely doesn't.
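
A minimal sketch treats a channel's access as the union of those three sources, so comparing two channels shows what the failing one lacks. The function, channel, workspace, bundle, and connector names are all hypothetical, and it leaves out any scope wider than the workspace.

```python
def access_sources(
    channel: str,
    workspace: str,
    assigned: dict[str, set[str]],
    bundles: dict[str, tuple[set[str], set[str]]],
) -> dict[str, set[str]]:
    """Hypothetical helper: map each connector to where the channel gets it from."""
    sources: dict[str, set[str]] = {}
    # Connectors assigned directly to the channel or its workspace.
    for place in (channel, workspace):
        for connector in assigned.get(place, set()):
            sources.setdefault(connector, set()).add(place)
    # Connectors held by a bundle that applies to the channel or its workspace.
    for name, (connectors, applies_to) in bundles.items():
        if applies_to & {channel, workspace}:
            for connector in connectors:
                sources.setdefault(connector, set()).add(f"bundle:{name}")
    return sources


# Placeholder data
assigned = {"#eng": {"tracker"}, "acme": {"wiki"}}
bundles = {"ops": ({"metrics"}, {"#eng"})}
working = access_sources("#eng", "acme", assigned, bundles)
failing = access_sources("#sales", "acme", assigned, bundles)
print(sorted(working.keys() - failing.keys()))  # ['metrics', 'tracker']
```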

**How to resolve**

Apply the connector to the failing channel:

1. Open the connector's page from the **Claude's connectors** tab under **Claude's access**.
2. Under **Assign access**, pick the credential in the **Access** column of the channel's workspace, or select **Add place** to add the channel.
3. Select **Save changes**.

See [Add a connector](/docs/claude-tag/admins/add-connections#add-a-connection). If a bundle holds the connector, add the channel to that bundle's **Where it applies** list instead. You can also move the work to a channel the connector already covers.

Test in a new thread, or ask Claude to use the service by name in the existing one. If the fix worked, asking `@Claude what can you access from this channel?` in a new thread lists the service.

### GitHub doesn't work in this channel

**What you see**

In the channel, Claude says it has no GitHub access or can't find a repository.

**What it means**

The cause is a repository that isn't granted to the channel, a stale thread, or a repository the GitHub App installation doesn't cover.

**How to resolve**

Go through these checks in order; the same checks, in the same order, apply when GitHub worked in a channel and then stopped.

1. **The repository granted to this channel**: open the channel from the **Channels** tab under **Claude's access** and check that the repository is in its **Claude's access** table, whether added on the channel's page, inherited from its workspace or the **Slack** page, or held by a bundle that applies there. [Grant repository access](/docs/claude-tag/admins/configure-github#grant-repository-access) covers granting it, and [Attach the bundle to a scope](/docs/claude-tag/admins/attach-to-scope) covers how access inherits. Granting makes the repository available to clone, but the code doesn't enter a session until a request names it.
2. **A fresh thread**: a new thread picks up every configuration change, so test in one before checking anything further. If the repository is granted, asking Claude to read a file from it works in a new thread.
3. **The GitHub App installation covers the repository**: if Claude reports a repository isn't available, isn't configured, or returned a 403, check the installation, since the app's repository selection is upstream of the grant in Claude. At [`claude.ai/admin-settings/source-control`](https://claude.ai/admin-settings/source-control), the organization that owns the repository should show **Connected** in the **GitHub** section.
   * If its row shows a **Needs permissions** status instead, the install is waiting on a GitHub organization owner. Click **Review permissions** to approve it on github.com. If you aren't a GitHub organization owner, click the **Not the GitHub owner? Send instructions** link on that page. In the dialog that opens, click **Copy message** to copy a request you can send to someone who is.
   * If the organization isn't listed at all, install the app with the **Add organization** button beside the **GitHub** heading (it reads **Connect** until a GitHub account is connected); [Link your GitHub organization](/docs/claude-tag/admins/configure-github#link-your-github-organization) covers both.

For GitHub Enterprise Server repositories, confirm [the GHE host is registered](/docs/claude-tag/admins/configure-github#github-enterprise-server) instead. The github.com App install doesn't cover them.
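
The ordered checks can be sketched as a function that stops at the first failure. The class and field names are hypothetical, you fill in the values by hand from the admin pages, and it assumes the GHE host check replaces only the installation check.

```python
from dataclasses import dataclass
from typing import Optional


@dataclass
class RepoCheck:
    """Hypothetical record of what you observed for one repository and channel."""

    granted_to_channel: bool
    tested_in_new_thread: bool
    install_status: Optional[str]  # "Connected", "Needs permissions", or None if unlisted
    install_covers_repo: bool
    enterprise_server: bool = False
    ghe_host_registered: bool = False


def first_fix(check: RepoCheck) -> Optional[str]:
    """Return the fix for the first failing check, or None if all pass."""
    if not check.granted_to_channel:
        return "grant the repository"
    if not check.tested_in_new_thread:
        return "retest in a new thread"
    # Assumption: for GHE, host registration replaces the installation check.
    if check.enterprise_server:
        return None if check.ghe_host_registered else "register the GHE host"
    if check.install_status is None:
        return "install the app"
    if check.install_status == "Needs permissions":
        return "get owner approval on github.com"
    if not check.install_covers_repo:
        return "add the repository to the installation"
    return None


print(first_fix(RepoCheck(True, False, "Connected", True)))  # retest in a new thread
```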

### I hit an authentication error and couldn't finish this turn

**What you see**

Claude posts in the thread:

> I hit an authentication error and couldn't finish this turn. This can be temporary (for example a GitHub rate limit) — mention me to retry in a few minutes. If it keeps happening, this session may lack access to a repository it needs, or its credentials or integration may need to be reconnected.

**What it means**

Claude's own request failed an authentication check partway through the turn, so it stopped, keeping the work done so far. The cause is usually temporary, such as a GitHub rate limit on the session's requests, and a retry a few minutes later clears it. When the message repeats, the session likely can't reach a repository it needs.

This message doesn't point at a service you connected. When a connected service's credential fails, Claude reports that as a tool error inside its reply, not with this notice. A DM sender whose seat doesn't qualify for DMs gets [Your Claude account is connected, but it doesn't have access in this organization](#your-claude-account-is-connected-but-it-doesn%E2%80%99t-have-access-in-this-organization) instead.

**How to resolve**

Have the requester mention Claude in the same thread after a few minutes; the session picks up where it stopped. If the message repeats on every retry, check the repository access for that channel with the steps in [GitHub doesn't work in this channel](#github-doesn%E2%80%99t-work-in-this-channel), then start a new thread. If access checks out and the message still recurs, contact [Anthropic support](https://support.claude.com) with the channel and the time it happened.

### Your Claude account is connected, but it doesn't have access in this organization

**What you see**

Claude replies in the DM:

> Your Claude account is connected, but it doesn't have access in this organization yet, usually because it needs a seat that includes Claude Code. A Claude admin can add one in your organization's settings. Once they do, mention me here and I'll pick this back up.

**What it means**

One-to-one DMs run on the user's own claude.ai account and need a qualifying seat, which this user doesn't have. To qualify, the user needs either a seat that includes Claude Code or, on the Enterprise plan, Cowork access on a **Standard** seat or a usage-based **Chat** seat. Mentioning `@Claude` in a channel doesn't depend on the sender's seat.
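
Written as a condition, the seat rule might look like the following sketch. The function and labels are hypothetical, and it assumes Cowork access is required on either Enterprise seat type.

```python
# Hypothetical labels for the two Enterprise seat types named above.
COWORK_SEATS = {"Standard", "usage-based Chat"}


def qualifies_for_dms(
    includes_claude_code: bool, plan: str, seat: str, has_cowork_access: bool
) -> bool:
    """Hypothetical helper for one-to-one DMs; channel mentions skip this check."""
    if includes_claude_code:
        return True
    # Assumption: Cowork access is needed on both seat types.
    return plan == "Enterprise" and has_cowork_access and seat in COWORK_SEATS


print(qualifies_for_dms(False, "Enterprise", "Standard", True))  # True
print(qualifies_for_dms(False, "Team", "Standard", True))  # False
```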

**How to resolve**

Assign the user a qualifying seat on the **Members** page at [`claude.ai/admin-settings/members`](https://claude.ai/admin-settings/members), then have them mention Claude in the same DM thread. If the fix worked, the DM gets a reply instead of this message.

## Session start errors

Session start errors appear before any work begins. Some are transient and clear on retry; the rest point to capacity or environment configuration.

### Still waiting for available capacity

**What you see**

Claude posts in the thread:

> Still waiting for available capacity — your request is queued and will start automatically. Replies in this thread are picked up automatically.

**What it means**

The session was created and is still waiting for compute to run it. Why it waits differs between Anthropic-hosted and self-hosted [environments](/docs/claude-tag/admins/customize#configure-the-environment-for-a-scope).

On an Anthropic-hosted environment, capacity is temporarily busy or the session is taking longer than usual to start, and the session normally starts on its own. If it never starts, Claude posts the [Session failed to start](#session-failed-to-start-the-session-container-never-connected) message instead.

On a [self-hosted environment](https://code.claude.com/docs/en/self-hosted-environments), no runner has claimed the session yet. The session waits in the environment's queue until a runner claims it.

**How to resolve**

On an Anthropic-hosted environment, wait; no action is needed.

On a self-hosted environment, use [Troubleshooting](https://code.claude.com/docs/en/self-hosted-environments-deploy#troubleshooting) in the self-hosted environments guide to find out why no runner is claiming the session. The queued session starts once a runner claims it.

Either way, users should reply in the same thread if they have more to add, since starting a new thread only queues a second session behind the first.
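
A toy queue shows why a reply helps and a new thread doesn't. This is a minimal sketch, assuming one session per thread and first-in, first-out ordering; `SessionQueue` and its methods are hypothetical and don't describe the real scheduler.

```python
from collections import deque


class SessionQueue:
    """Hypothetical model: one session per thread, claimed in FIFO order."""

    def __init__(self) -> None:
        self.waiting: deque = deque()  # Thread IDs waiting for compute
        self.messages: dict = {}       # Thread ID -> messages posted so far

    def post(self, thread: str, text: str) -> None:
        if thread not in self.messages:
            # A new thread creates a new session at the back of the queue.
            self.messages[thread] = []
            self.waiting.append(thread)
        # A reply joins the existing session and keeps its place in line.
        self.messages[thread].append(text)

    def claim(self) -> tuple:
        """Hand the oldest waiting session to a runner."""
        thread = self.waiting.popleft()
        return thread, self.messages[thread]


queue = SessionQueue()
queue.post("thread-1", "Fix the build")
queue.post("thread-1", "Also update the changelog")  # Reply: no new session
queue.post("thread-2", "Fix the build")              # New thread: second session
print(list(queue.waiting))  # ['thread-1', 'thread-2']
```

In this model, the first session starts with both of its messages, while the repeated request in the new thread waits behind it.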

### Session failed to start: the session container never connected

**What you see**

Claude posts in the thread:

> Session failed to start: the session container never connected — please try again

**What it means**

The session's compute container didn't come up in time. This is transient.

**How to resolve**

Mention Claude in the same thread to retry. If the retry worked, the session starts and Claude begins the task.

### Something went wrong starting a session

**What you see**

Claude posts in the thread:

> Something went wrong starting a session. Try again in a moment.

When Claude can name the cause, it posts one of these instead:

| Message | Cause and fix |
| - | - |
| "That message didn't get through to Claude." | Requests arrived faster than Claude could accept them at that moment; wait a few seconds, then mention Claude again |
| A message naming a specific repository that isn't available or isn't configured | The repository isn't granted for this channel; see [GitHub doesn't work in this channel](#github-doesn%E2%80%99t-work-in-this-channel) |
| "That environment or repo isn't configured for Claude Code. Check claude.ai/code and try again." | The scope's pinned environment isn't set up; see [Channel sessions use the wrong environment](#channel-sessions-use-the-wrong-environment-or-can%E2%80%99t-find-one) |
| "Claude is having trouble starting sessions right now. Try again in a minute." | The service that runs sessions is briefly unavailable; retry |
| "You don't have permission to start a session here." | A permission check refused to start the session; when Claude knows which check failed, the message names it |
| "Session failed to start: the environment's setup script exited with an error. Fix the setup script in your environment settings, then mention Claude in this thread to retry." | The setup script of the [environment the scope uses](/docs/claude-tag/admins/customize#configure-the-environment-for-a-scope) exited with an error; every session in that scope runs the same script at start, so fix the script, then mention Claude in the thread |

**What it means**

This is the catch-all for session-start failures that don't map to a more specific message, so the cause varies. It's usually transient.

**How to resolve**

Mention Claude again in the same thread before changing any configuration; the retry usually clears it. If a specific message from the table above appears instead, follow its row.
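
If you triage these reports often, the table reduces to a lookup from message text to next step. This is a minimal sketch, assuming the messages keep the wording shown on this page; `RULES` and `next_step` are hypothetical helpers, not part of Claude Tag.

```python
# Hypothetical lookup: a fragment of each message paired with its next step.
# Assumption: the wording matches the messages quoted on this page.
RULES = [
    ("get through to Claude", "Wait a few seconds, then mention Claude again"),
    ("configured for Claude Code", "Check the scope's pinned environment"),
    ("trouble starting sessions", "Retry in a minute"),
    ("have permission to start a session", "Look for the check the message names"),
    ("setup script exited with an error", "Fix the setup script, then retry"),
    ("Something went wrong starting a session", "Mention Claude again in the thread"),
]


def next_step(message: str) -> str:
    """Return the next step for the first fragment found in the message."""
    for fragment, action in RULES:
        if fragment in message:
            return action
    # The repository message has no fixed wording here, so it needs a person.
    return "Read the message; if it names a repository, check the channel's grant"


print(next_step("Something went wrong starting a session. Try again in a moment."))
# Mention Claude again in the thread
```

Unrecognized messages fall through to a manual check rather than a retry, because retrying doesn't grant a missing repository.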

### Channel sessions use the wrong environment, or can't find one

**What you see**

Sessions in a channel start on an environment you didn't expect, or they fail to start with the "That environment or repo isn't configured for Claude Code" message from the table above.

**What it means**

Sessions run on the environment or runner pool set on the nearest scope or by a matching [channel rule](/docs/claude-tag/admins/attach-to-scope#set-the-environment-for-channels-by-name). When neither sets one, they run on the organization's default environment. [Which environment a channel's sessions use](/docs/claude-tag/admins/customize#which-environment-a-channel%E2%80%99s-sessions-use) gives the order of precedence, and [Configure the environment for a scope](/docs/claude-tag/admins/customize#configure-the-environment-for-a-scope) covers the picker. The picker only lists environments scoped to the organization.
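
To trace which setting wins, it can help to model the choice as "first setting found, otherwise the default". This is a minimal sketch: the function names and environment names are hypothetical, and `settings` lists scopes nearest first and leaves out channel rules, so take the full order from the linked page.

```python
from typing import List, Optional, Tuple


def resolve_environment(
    settings: List[Tuple[str, Optional[str]]], org_default: str
) -> Tuple[str, str]:
    """Hypothetical helper: return (source, environment) for the first one set."""
    for source, environment in settings:
        if environment is not None:
            return source, environment
    # Nothing is set, so the default applies.
    return "organization default", org_default


def picker_options(environments: List[Tuple[str, str]]) -> List[str]:
    """Hypothetical helper: keep only environments the organization owns."""
    return [name for name, owner in environments if owner == "organization"]


# Scopes listed nearest first.
settings = [("channel", None), ("workspace", "env-build"), ("Slack", None)]
print(resolve_environment(settings, "env-default"))  # ('workspace', 'env-build')

environments = [("env-build", "organization"), ("env-mine", "individual")]
print(picker_options(environments))  # ['env-build']
```

Returning the source along with the environment shows where to make the change when a channel lands on an environment you didn't expect.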

**How to resolve**

If the environment you want isn't in the picker, create it as an [organization-shared environment](https://code.claude.com/docs/en/cloud-environments#organization-shared-environments) from the **Cloud environments** page in [admin settings](https://claude.ai/admin-settings), then pin it on the scope. Don't create it at [`claude.ai/code`](https://claude.ai/code): environments you create there belong to your individual account, so they never appear in the picker. If the fix worked, a new thread's session runs on the pinned environment. See the [glossary entry on environments](/docs/claude-tag/concepts/glossary#environment).

If a channel rule sets the environment, the line under **Environment** on the channel's page names the rule. Slack Connect channels and channels with channel-only access [don't use the rule's environment](/docs/claude-tag/admins/attach-to-scope#which-sessions-use-an-environment-set-by-name). For any other channel, open that rule from the **Channels** tab. If the rule's page warns that the environment no longer exists or is limited to some members, choose another environment or **Inherit**.
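
The channel rule checks can be laid out as an ordered decision. This is a minimal sketch; `check_channel_rule` and its parameters are hypothetical stand-ins for what you read on the channel's page and the rule's page.

```python
from typing import Optional


def check_channel_rule(
    rule: Optional[str],
    slack_connect: bool = False,
    channel_only_access: bool = False,
    environment_exists: bool = True,
    limited_to_some_members: bool = False,
) -> str:
    """Hypothetical checklist for a channel whose environment looks wrong."""
    if rule is None:
        return "No rule is named; check the scope's environment"
    if slack_connect or channel_only_access:
        # These channels don't use an environment set by a rule.
        return "Rule's environment isn't used in this channel"
    if not environment_exists or limited_to_some_members:
        return f"Open {rule} and choose another environment or Inherit"
    return f"{rule} shows no environment warning"


# "eng-rule" is a hypothetical rule name.
print(check_channel_rule("eng-rule", environment_exists=False))
# Open eng-rule and choose another environment or Inherit
```

The channel type is checked before the rule's warnings because editing the rule has no effect on a channel that doesn't use its environment.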

## Related resources

* [Setup overview](/docs/claude-tag/admins/setup-overview): walk through the setup steps again if the failure points to one you skipped
* [User troubleshooting](/docs/claude-tag/users/troubleshooting): for problems people hit in channels
* [Give feedback](https://support.claude.com): when it's a bug, not a configuration issue