# Manage workspaces and versions
Source: https://claude.com/docs/claude-tag/admins/workspaces

Connect more Slack workspaces or an Enterprise Grid to Claude Tag, choose which Claude Tag version each channel uses, and disconnect a workspace.

This page covers managing Slack workspace pairings after initial setup: adding more workspaces, installing the app and pairing across a Slack Enterprise Grid, choosing which Claude Tag version each workspace or channel runs, turning Claude on or off on the Team plan, and disconnecting a workspace.

A workspace pairing links one Slack workspace (or Enterprise Grid) to your Claude organization so `@Claude` can run there. Your first pairing was created during [setup](/docs/claude-tag/admins/setup-overview). To add more, you must be an Owner in your Claude organization, and a Workspace Admin (or Grid Org Admin) in the Slack workspace you're adding.

## Pair another workspace

You can connect multiple Slack workspaces to one Claude organization, but each Slack workspace or Enterprise Grid pairs with only one Claude organization at a time.

To move a pairing to a different Claude organization, an Owner in the organization that currently holds it must [disconnect it](#revoke-a-pairing) first. Until then, Claude Tag refuses the new pairing as [already connected to a different organization](/docs/claude-tag/admins/troubleshooting#already-connected-to-a-different-organization). Once the pairing moves, changes the previous organization's admins make in their settings no longer reach that workspace.

If your company has more than one Claude organization (a subsidiary with its own, for example), agree on which one holds the pairing before connecting.
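
The one-organization-at-a-time rule can be sketched as a small registry. This is an illustrative model, not a Claude Tag API: the class, method, error, and organization names are hypothetical.

```python
from typing import Optional


class AlreadyConnectedError(Exception):
    """Hypothetical error standing in for the refused pairing."""


class PairingRegistry:
    """Hypothetical model: each workspace or Grid has at most one holder."""

    def __init__(self) -> None:
        self._holder: dict[str, str] = {}

    def holder(self, slack_id: str) -> Optional[str]:
        return self._holder.get(slack_id)

    def pair(self, slack_id: str, org: str) -> None:
        current = self._holder.get(slack_id)
        # Refused while a different organization holds the pairing.
        if current is not None and current != org:
            raise AlreadyConnectedError(f"{slack_id} is held by {current}")
        self._holder[slack_id] = org

    def disconnect(self, slack_id: str, org: str, role: str) -> None:
        # Only an Owner in the organization that holds the pairing may remove it.
        if role != "Owner" or self._holder.get(slack_id) != org:
            raise PermissionError("an Owner in the holding organization must disconnect")
        del self._holder[slack_id]


# Hypothetical names: move a workspace from a parent company to a subsidiary.
registry = PairingRegistry()
registry.pair("sales-ws", "parent-org")
registry.disconnect("sales-ws", "parent-org", role="Owner")
registry.pair("sales-ws", "subsidiary-org")
```

In this sketch, skipping the `disconnect` call makes the second `pair` call raise `AlreadyConnectedError`.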

**1. Open the pairing dialog**

Go to [**Claude's access > Channels > Slack**](https://claude.ai/admin-settings/claude-tag/channels/slack). On the **General** tab, under **Connected workspaces**, click **Connect new**.

**2. Get a pairing code from Slack**

In any channel of the new workspace, send `@Claude connect` with no other text, either as a new top-level message or in a thread where Claude isn't already working. Then paste the code Claude sends you into the dialog.

Pick a channel that belongs to just the new workspace. Claude can decline to reply in [guest and shared channels](/docs/claude-tag/admins/troubleshooting#guest-and-shared-channels).

**3. Finish the dialog and launch**

Once the code is accepted, click **Next**, work through the dialog's remaining steps, and click **Launch Claude** on the last one.

> [!NOTE]
>
> If your organization used the earlier Claude in Slack app, the new workspace is added alongside your existing one, not in place of it.

**You'll see:** the new workspace in the **Connected workspaces** list with the status **Active**, and as a row on the **Channels** tab.

## Set up Claude Tag on Enterprise Grid

On Slack Enterprise Grid, installing the Claude app takes two Slack actions instead of one. A Slack Org Owner or Org Admin installs the app once for the entire Slack organization, then adds the installed app to each workspace where people will use Claude. After that, an Owner in your Claude organization pairs the whole Grid with a single Grid-wide pairing code.

### Install the app across the Grid

**1. Sign in to a workspace in the Grid**

As a Slack Org Owner or Org Admin, sign in to one of the Grid's workspaces rather than the Slack organization admin dashboard. Slack offers **Install to entire organization** only when you start from inside a workspace.

**2. Install to the entire organization**

On the [Claude for Slack](https://claude.com/claude-for-slack) listing, select **Add to Slack > Install to entire organization**.

If some workspaces in the Grid already installed the app on their own, leave those installations in place and choose **Install to entire organization** anyway. Don't uninstall first, because uninstalling the app from a workspace [deletes that workspace's Claude data](/docs/claude-tag/concepts/data-lifecycle#actions-in-slack).

**3. Add the app to each workspace**

From the Slack organization admin dashboard, add the Claude app to each workspace where people will use Claude. Until the app is added to a workspace, people there can't invite or mention `@Claude`.

### Pair an Enterprise Grid

To get the Grid's pairing codes, a Slack Org Owner or Org Admin sends `@Claude connect`, with no other text, in a channel of any workspace in the Grid. Claude's reply includes two codes, one beginning `enterprise_` and one beginning `workspace_`. The `enterprise_` code pairs every workspace in the Grid that isn't already paired on its own. The `workspace_` code pairs only the workspace where `@Claude connect` was sent.
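
A minimal sketch of which workspaces each code pairs. Only the two prefixes come from this page; the function, the workspace names, and the text after each prefix are hypothetical placeholders.

```python
def workspaces_paired_by(
    code: str, sent_from: str, grid: set[str], already_paired: set[str]
) -> set[str]:
    """Hypothetical helper: the workspaces a pairing code would cover."""
    if code.startswith("enterprise_"):
        # Every Grid workspace that isn't already paired on its own.
        return grid - already_paired
    if code.startswith("workspace_"):
        # Only the workspace where `@Claude connect` was sent.
        return {sent_from}
    raise ValueError("unrecognized code prefix")


# Hypothetical workspace names and placeholder codes.
grid = {"eng", "sales", "support"}
grid_wide = workspaces_paired_by("enterprise_EXAMPLE", "eng", grid, {"sales"})
single = workspaces_paired_by("workspace_EXAMPLE", "eng", grid, {"sales"})
print(sorted(grid_wide))  # ['eng', 'support']
print(sorted(single))  # ['eng']
```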

Paste the `enterprise_` code in one of these places:

* **During setup:** paste the code into the **Paste the pairing code** field on the [setup page](/docs/claude-tag/admins/setup-overview#pair-your-slack-workspace)
* **After setup:** click **Connect new** under **Connected workspaces** on the **Slack** page, as in [Pair another workspace](#pair-another-workspace), and paste the code into the dialog. If a workspace you've already paired belongs to a Grid you haven't paired, the list also has an **Enterprise Grid** row with the status **Not connected**, and **Connect** on that row opens the same dialog.

> [!NOTE]
>
> Leave the workspaces you've already paired connected while you pair the Grid. They stay paired and keep their Claude data.

**You'll see:** the Grid in the **Connected workspaces** list with **Enterprise Grid** and **Active** in the **Status** column.

Claude answers a one-to-one direct message according to the pairing of the sender's home workspace, so only the Grid-wide pairing covers DMs from every workspace in the Grid.
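
The lookup might be modeled as follows, assuming the sender's home workspace belongs to the Grid and that a workspace's own pairing takes precedence over the Grid-wide one. The function and all names are hypothetical.

```python
from typing import Optional


def pairing_for_dm(
    home_workspace: str,
    workspace_pairings: dict[str, str],
    grid_pairing: Optional[str],
) -> Optional[str]:
    """Hypothetical helper: the pairing that covers a sender's DM, if any."""
    # Assumption: the home workspace's own pairing wins; the Grid is the fallback.
    return workspace_pairings.get(home_workspace, grid_pairing)


# Hypothetical setup: only "eng" is paired on its own.
pairings = {"eng": "org-a"}
print(pairing_for_dm("sales", pairings, grid_pairing=None))  # None
print(pairing_for_dm("sales", pairings, grid_pairing="org-a"))  # org-a
```

Without a Grid-wide pairing, a sender whose home workspace is unpaired has no pairing to fall back on.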

To move the Grid-wide pairing to a different Claude organization, an Owner in the Claude organization that holds it disconnects the Grid first. Disconnecting deletes the Claude-side data listed under [Revoke a pairing](#revoke-a-pairing) for every workspace the Grid-wide pairing covered. Messages Claude already posted stay in Slack.

### Who can use Claude when one workspace in a Grid is paired

Pairing one workspace with its [`workspace_` code](#pair-an-enterprise-grid) decides which Claude organization's settings and billing apply in that workspace's channels. By default, these people in the Grid can use Claude under your organization:

* **Members of the paired workspace.** They can use Claude in channels that belong to that workspace alone, with or without a Claude account. That includes people who also belong to other workspaces in the Grid.
* **People from unpaired workspaces.** They can reach Claude in a channel shared with your workspace, under the conditions in [Channels shared with an unpaired workspace](/docs/claude-tag/admins/restrict-access#channels-shared-with-an-unpaired-workspace).

To limit Claude to people in your Claude organization, [restrict who can use Claude](/docs/claude-tag/admins/restrict-access#restrict-who-can-use-claude).
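
The two default cases in this section can be sketched as a lookup, assuming no restriction is in place. The function and its parameters are hypothetical; `shared_conditions_met` stands in for the shared-channel conditions on the linked page, and `None` marks combinations this section doesn't cover.

```python
from typing import Optional


def can_use_by_default(
    member_of_paired_workspace: bool,
    channel_is_shared: bool,
    shared_conditions_met: bool = False,  # hypothetical stand-in for the linked conditions
) -> Optional[bool]:
    """Hypothetical helper for the default access rules."""
    if member_of_paired_workspace and not channel_is_shared:
        # No Claude account is needed in the paired workspace's own channels.
        return True
    if not member_of_paired_workspace and channel_is_shared:
        return shared_conditions_met
    # Not covered by the two default cases.
    return None


print(can_use_by_default(True, False))  # True
print(can_use_by_default(False, True, shared_conditions_met=False))  # False
```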

## Turn Claude Tag on or off and set the version for a scope

Each workspace and channel has its own page with two controls: an enable switch that turns Claude on or off there, and a **Claude Tag version** setting. On the Team plan, a [single switch on the **Slack** page](#turn-claude-tag-on-or-off-on-the-team-plan) replaces them. To open a workspace's or channel's page, go to [`claude.ai/admin-settings/claude-tag`](https://claude.ai/admin-settings/claude-tag), open the **Channels** tab under **Claude's access**, and select the workspace or channel. To find a channel, search for it by name.

The enable switch, **Enable Claude Tag in this workspace** or **Enable Claude Tag in this channel**, sits at the top of the page's **General** tab. While the switch is off, Claude doesn't respond to @-mentions there. One-to-one direct messages from members who have connected a Claude account are unaffected. Turning the switch on sets the workspace or channel to the **New** version. To make it follow its parent again, click **Use inherited setting** under the switch.

The **Claude Tag version** setting is on the page's **Advanced** tab and is unavailable while Claude Tag is off there. Choosing **Inherit** clears the workspace's or channel's own setting entirely, so it also follows its parent for on or off.

| Label | Effect |
| :- | :- |
| **New** | Claude Tag. Bundles, skills, and custom instructions apply |
| **Legacy (disabled)** | The earlier per-user Claude in Slack. In channels, a mention gets [a notice or no reply](/docs/claude-tag/admins/restrict-access#migrate-from-the-earlier-claude-in-slack) instead of an answer. The option appears only for a scope that's still set to it on its own page; see [Migrate from the earlier app](/docs/claude-tag/admins/migrate-from-earlier) |
| **Inherit** | Use the parent's value. Not shown on the **Slack** page |
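
Inheritance can be sketched as a walk from channel to workspace to the **Slack** page that stops at the first scope with its own setting. The class, method names, and string values are hypothetical.

```python
from dataclasses import dataclass
from typing import Optional


@dataclass
class Scope:
    """Hypothetical model of the Slack page, a workspace, or a channel."""

    name: str
    parent: Optional["Scope"] = None
    # Values in this sketch: "new", "legacy", "off", or None for Inherit.
    setting: Optional[str] = None

    def enable(self) -> None:
        self.setting = "new"  # turning the switch on selects New

    def disable(self) -> None:
        self.setting = "off"

    def inherit(self) -> None:
        if self.parent is None:
            raise ValueError("the top scope has no parent to inherit from")
        self.setting = None  # clears both the version and the on or off choice

    def effective(self) -> str:
        scope: Optional[Scope] = self
        while scope is not None:
            if scope.setting is not None:
                return scope.setting
            scope = scope.parent
        raise ValueError("the top scope needs a setting")


slack = Scope("Slack page", setting="new")
workspace = Scope("workspace", parent=slack)
channel = Scope("channel", parent=workspace)

workspace.disable()
print(channel.effective())  # off
channel.enable()
print(channel.effective())  # new
channel.inherit()
print(channel.effective())  # off
```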

The **Respond in all channels** switch is at the top of the **General** tab on the **Slack** page, which sets the default for every workspace and channel. Turning it off doesn't stop Claude in a workspace or channel whose own enable switch is on. On the Enterprise plan, launching setup for a single workspace turns on that workspace's enable switch, so Claude keeps responding there. Direct messages from members who have connected a Claude account are unaffected.

Switching a workspace or channel between **New** and **Inherit** is reversible; see [Migrate from the earlier app](/docs/claude-tag/admins/migrate-from-earlier).

### What each Claude Tag switch turns off

Each of these switches turns Claude off in a different part of Slack. To stop only direct messages, see [Allow or disable direct messages](/docs/claude-tag/admins/restrict-access#allow-or-disable-direct-messages).

| Switch | Where it is | When it's off |
| :- | :- | :- |
| **Enable Claude Tag in Slack** | The top of [Claude Tag admin settings](https://claude.ai/admin-settings/claude-tag) | Claude is off in every channel and in direct messages |
| **Respond in all channels** | The top of the **General** tab on the [**Slack** page](https://claude.ai/admin-settings/claude-tag/channels/slack) | Claude is off in channels, except where the channel's or its workspace's own enable switch is on |
| **Respond in channels** | The same place as **Respond in all channels**, [on the Team plan](#turn-claude-tag-on-or-off-on-the-team-plan) | Claude is off in the channels of every connected workspace |
| **Enable Claude Tag in this workspace** | The top of the **General** tab on the workspace's page | Claude is off in that workspace's channels, except a channel whose own enable switch is on |
| **Enable Claude Tag in this channel** | The top of the **General** tab on the channel's page | Claude is off in that channel |
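
Read together, the table suggests an order of precedence: the organization-wide switch first, then the most specific switch that has its own value. A minimal sketch, leaving out the Team plan's **Respond in channels** switch, **Legacy (disabled)**, and channels shared across workspaces; the function and parameter names are hypothetical.

```python
from typing import Optional


def responds_in_channel(
    enabled_in_slack: bool,
    respond_in_all_channels: bool,
    workspace_switch: Optional[bool] = None,  # None means inherited
    channel_switch: Optional[bool] = None,  # None means inherited
) -> bool:
    """Hypothetical helper combining the switches in the table."""
    if not enabled_in_slack:
        return False  # off everywhere, whatever the other switches say
    # The most specific switch with its own value decides.
    for switch in (channel_switch, workspace_switch):
        if switch is not None:
            return switch
    return respond_in_all_channels


print(responds_in_channel(True, False, workspace_switch=True))  # True
print(responds_in_channel(True, True, workspace_switch=False))  # False
print(responds_in_channel(False, True, channel_switch=True))  # False
```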

For a channel shared across workspaces in an Enterprise Grid, see [Limit Claude in a channel shared across workspaces](/docs/claude-tag/admins/restrict-access#limit-claude-in-a-channel-shared-across-workspaces).

## Turn Claude Tag on or off on the Team plan

On the [Team plan](https://claude.com/pricing), one switch turns Claude on or off in the channels of every connected Slack workspace: **Respond in channels**, at the top of the **General** tab at [**Claude's access > Channels > Slack**](https://claude.ai/admin-settings/claude-tag/channels/slack). The switch doesn't override a workspace that was turned off on its own.

On the Enterprise plan, and in a Team organization whose Slack configuration can't be expressed as one on-or-off choice, the **Slack** page shows **Respond in all channels** instead, and each workspace and channel page has its own enable switch and **Claude Tag version** setting. A Team organization gets those controls when any of these is true:

* The **Slack** page, a workspace, or a channel is set to **Legacy (disabled)**
* A workspace or channel is set to **New** on its own page
* A channel is switched off on its own page
* A bundle or connector is added directly to a channel

For those controls, see [Turn Claude Tag on or off and set the version for a scope](#turn-claude-tag-on-or-off-and-set-the-version-for-a-scope).
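
The four Team-plan conditions can be sketched as one check over every scope. The data class, its fields, and the string values are hypothetical stand-ins for the admin settings.

```python
from dataclasses import dataclass
from typing import Optional


@dataclass
class ScopeConfig:
    """Hypothetical record for one scope's own settings."""

    kind: str  # "slack", "workspace", or "channel"
    own_version: Optional[str] = None  # "new", "legacy", or None
    switched_off: bool = False
    direct_attachments: int = 0  # bundles or connectors added directly


def shows_per_scope_controls(plan: str, scopes: list[ScopeConfig]) -> bool:
    """Hypothetical helper: True when the single Team switch is not shown."""
    if plan == "enterprise":
        return True
    return any(
        s.own_version == "legacy"
        or (s.kind in ("workspace", "channel") and s.own_version == "new")
        or (s.kind == "channel" and s.switched_off)
        or (s.kind == "channel" and s.direct_attachments > 0)
        for s in scopes
    )


channel_off = [ScopeConfig("channel", switched_off=True)]
workspace_off = [ScopeConfig("workspace", switched_off=True)]
print(shows_per_scope_controls("team", channel_off))  # True
print(shows_per_scope_controls("team", workspace_off))  # False
```

A workspace that was turned off on its own isn't among the listed conditions, so in this sketch it leaves the single switch in place.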

### Turn Claude off in channels

Turn off **Respond in channels** on the **Slack** page. An @-mention in any channel gets "Claude is disabled in this channel" while the switch is off. One-to-one direct messages from members who have connected a Claude account keep working. To stop those too, go to [`claude.ai/admin-settings/claude-tag`](https://claude.ai/admin-settings/claude-tag), click **Edit** on the **Direct messages** row, and turn off [**Allow direct messages**](/docs/claude-tag/admins/restrict-access#allow-or-disable-direct-messages). For members who haven't connected an account, see [Stop direct messages from members without a Claude account](/docs/claude-tag/admins/restrict-access#stop-direct-messages-from-members-without-a-claude-account).

### Turn Claude back on

Turn on **Respond in channels** on the **Slack** page. Everything you set on the **Slack** page and on each workspace's and channel's page, such as [bundles](/docs/claude-tag/admins/attach-to-scope) and [custom instructions](/docs/claude-tag/admins/attach-to-scope#add-custom-instructions), applies again. A workspace that was turned off on its own stays off, along with its channels.
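
A minimal sketch of this behavior: the switch only gates whether saved settings apply and never changes them. It assumes **Enable Claude Tag in Slack** is on; the class, function, and bundle name are hypothetical.

```python
from dataclasses import dataclass, field
from typing import Optional


@dataclass
class Workspace:
    """Hypothetical record of a workspace's saved settings."""

    turned_off_on_its_own: bool = False
    bundles: list[str] = field(default_factory=list)


def applied_bundles(respond_in_channels: bool, ws: Workspace) -> Optional[list[str]]:
    """Return the bundles in effect, or None when Claude is off in the workspace."""
    if not respond_in_channels or ws.turned_off_on_its_own:
        return None  # nothing applies, but ws.bundles is left untouched
    return list(ws.bundles)


ws = Workspace(bundles=["example-bundle"])  # hypothetical bundle name
print(applied_bundles(False, ws))  # None
print(applied_bundles(True, ws))  # ['example-bundle']
```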

### Turn Claude off for the whole organization

Go to [`claude.ai/admin-settings/claude-tag`](https://claude.ai/admin-settings/claude-tag) and turn off the **Enable Claude Tag in Slack** switch at the top of the page. This turns Claude off in direct messages as well as in channels.

### Keep Claude out of specific channels

The **Respond in channels** switch has no per-channel setting. Add [blocked channel patterns](/docs/claude-tag/admins/restrict-access#block-or-auto-join-channels-by-name) for those channels instead.

### Notices that settings aren't applied

When a workspace's or channel's page shows a notice that its settings aren't applied, nothing you set there is lost.

| Notice | What to do |
| :- | :- |
| "These settings aren't applied while Claude Tag is disabled. They're saved and will take effect once it's enabled." | Turn on **Respond in channels** on the **Slack** page |
| "These settings aren't applied while Claude Tag is turned off for this workspace or channel; the org-wide Enable Claude Tag setting doesn't override that. They're saved and will take effect once it's turned back on." | The workspace, or the channel's workspace, was turned off on its own, and **Respond in channels** doesn't override that. While you have the single switch, the admin page has no control for that workspace setting |
| "These settings aren't applied while Claude Tag setup is incomplete for this workspace or channel." | Select the **Resume** *workspace* **setup** button beside the notice and finish that workspace's setup. On a channel's page, the button's label names the channel's workspace |
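
The three causes in the table can be sketched as a checklist. This page doesn't say which notice appears when several causes apply at once, so the hypothetical helper lists every matching cause rather than picking one; the labels are shortened for illustration.

```python
def reasons_not_applied(
    respond_in_channels: bool, workspace_off_on_its_own: bool, setup_complete: bool
) -> list[str]:
    """Hypothetical helper: every cause from the table that currently applies."""
    checks = [
        (not respond_in_channels, "disabled"),
        (workspace_off_on_its_own, "workspace turned off"),
        (not setup_complete, "setup incomplete"),
    ]
    # An empty list means none of the three causes applies.
    return [label for applies, label in checks if applies]


print(reasons_not_applied(False, False, False))  # ['disabled', 'setup incomplete']
```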

## Revoke a pairing

Go to [**Claude's access > Channels > Slack**](https://claude.ai/admin-settings/claude-tag/channels/slack). Under **Connected workspaces** on the **General** tab, click **Disconnect** on the workspace's row, type the workspace's name to confirm, and click **Disconnect**. While **Enable Claude Tag in Slack** is off, the same list appears under **Claude Tag in Slack** in Claude Tag admin settings.

Claude stops responding in that workspace's channels immediately, and your organization is no longer billed for Claude usage there. One-to-one direct messages from members who have connected a Claude account run on the member's own account, so they keep working until the deletion below removes the member's account link. A member who reconnects their account afterward can use direct messages again while the app stays installed.

> [!WARNING]
>
> When you disconnect a workspace, Anthropic deletes its Claude data:
>
> * The workspace's sessions and their transcripts, including members' direct-message conversations with Claude in that workspace
> * Its channel, workspace, and direct-message memory
> * The routines set up in its channels, and the artifacts published from them
> * Its scopes, with their instructions and bundle bindings
> * The links between members' Slack and Claude accounts
>
> Deletion starts as soon as you confirm and runs to completion in the background. This can't be undone. Routines a person set up in a one-to-one direct message with Claude belong to that person's account and keep running.

Bundles belong to your organization, not to a workspace, so they stay available to add to other workspaces and channels. Only their bindings to the disconnected workspace and its channels are deleted.
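
The split between what a disconnect deletes and what it keeps can be sketched as a filter by ownership. The category keys, record shapes, and names are hypothetical and don't describe how Anthropic stores this data.

```python
# Hypothetical category names for data that belongs to a workspace.
WORKSPACE_OWNED = {
    "sessions", "memory", "channel_routines", "artifacts",
    "scopes", "bundle_bindings", "account_links",
}


def after_disconnect(data: dict[str, list[dict]], workspace: str) -> dict[str, list[dict]]:
    """Return a copy without the workspace's own records; keep everything else."""
    return {
        kind: [
            record for record in records
            if kind not in WORKSPACE_OWNED or record["workspace"] != workspace
        ]
        for kind, records in data.items()
    }


before = {
    "sessions": [{"workspace": "eng"}, {"workspace": "sales"}],
    "bundle_bindings": [{"workspace": "eng", "bundle": "example-bundle"}],
    "bundles": [{"name": "example-bundle"}],  # owned by the organization
    "dm_routines": [{"owner": "example-member"}],  # owned by the person's account
}
remaining = after_disconnect(before, "eng")
print(remaining["sessions"])  # [{'workspace': 'sales'}]
print(remaining["bundle_bindings"])  # []
```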

After you disconnect, the workspace leaves the **Connected workspaces** list. If it was your only connected workspace, the top of Claude Tag admin settings shows that it was disconnected from Slack, with a **Reconnect** button. **Reconnect** reopens the pairing dialog, where you redeem a fresh code from `@Claude connect`.

The Slack app stays installed, so a workspace admin can send `@Claude connect` in the workspace to pair it again, with the same Claude organization or a different one. If you intend the data to be deleted, wait a few minutes before pairing the workspace to the same organization again, because a new pairing that arrives while the deletion is still starting can cancel it. Once the deletion has run, the new pairing starts without the deleted data.

Uninstalling the app from the workspace in Slack deletes the same data, whether or not you disconnected first, with [an exception on Enterprise Grid](/docs/claude-tag/concepts/data-lifecycle#actions-in-slack); see [Quiet or remove Claude Tag](/docs/claude-tag/admins/restrict-access#quiet-or-remove-claude-tag).

## Related resources

* [Data lifecycle and deletion](/docs/claude-tag/concepts/data-lifecycle): what disconnecting deletes, what it keeps, and what other actions do to Claude-side data
* [Migrate from the earlier app](/docs/claude-tag/admins/migrate-from-earlier): the upgrade path and what changes for existing users
* [Pair your Slack workspace](/docs/claude-tag/admins/setup-overview#pair-your-slack-workspace): the first pairing, with the Slack-admin handoff